# Capabilities and Limitations

## What Claude Can Do

- **Respond in a Single Comment**: Posts one initial comment and updates it with progress and results
- **Answer Questions**: Analyzes code and provides explanations
- **Implement Code Changes**: Makes simple to moderate code changes on request
- **Prepare Pull Requests**: Creates commits on a branch and links to a prefilled PR creation page
- **Perform Code Reviews**: Analyzes PR changes and provides detailed feedback
- **Smart Branch Handling**:
  - When triggered on an **issue**: Always creates a new branch for the work
  - When triggered on an **open PR**: Pushes directly to the existing PR branch (for a PR from a fork, to a `pr-N` branch in your repository instead)
  - When triggered on a **closed PR**: Creates a new branch since the original is no longer active
- **View GitHub Actions Results**: When the `actions: read` permission is configured, can access workflow runs, job logs, and test results for the PR it is tagged on (see [Additional Permissions for CI/CD Integration](./configuration.md#additional-permissions-for-cicd-integration))
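
The branch rules above, plus the fork case described under "What Claude Cannot Do", can be sketched as a small decision function. This is an illustration, not the action's source code. The `Trigger` type and the `target_branch` name are hypothetical.

```python
from dataclasses import dataclass
from typing import Optional


@dataclass(frozen=True)
class Trigger:
    """Hypothetical summary of the event that invoked Claude."""

    kind: str  # "issue" or "pr"
    is_open: bool = True
    head_branch: str = ""  # the PR's own branch; unused for issues
    from_fork: bool = False


def target_branch(trigger: Trigger, allow_fork_prs: bool = False) -> Optional[str]:
    """Return the one branch Claude may push to for this trigger."""
    is_pr = trigger.kind == "pr"

    # PRs from forks are skipped unless allow_fork_prs is set to true.
    if is_pr and trigger.from_fork and not allow_fork_prs:
        return None

    # Issues and closed PRs get a new branch.
    if not is_pr or not trigger.is_open:
        return "<new branch>"

    # Open fork PR: a pr-N branch in your repository.
    if trigger.from_fork:
        return "pr-N"

    # Open PR from the same repository: push to its existing branch.
    return trigger.head_branch
```

For example, `target_branch(Trigger("pr", head_branch="fix-typo"))` returns `"fix-typo"`, while the same PR opened from a fork resolves to `"pr-N"` once `allow_fork_prs=True` is passed.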

## What Claude Cannot Do

The action doesn't give Claude tools for the operations below. However, in [auto mode](./usage.md#permission-mode), the default, a tool call outside your allow rules can still run if the safety review passes it. To enforce your allow rules as a strict list, use `--permission-mode acceptEdits`.

- **Submit PR Reviews**: Claude cannot submit formal GitHub PR reviews
- **Approve PRs**: For security reasons, Claude cannot approve pull requests
- **Push to Other Branches**: By default, Claude can only push to the branch it was set up on: a new branch for an issue or closed PR, or the branch of an open PR. A PR from a fork requires [`allow_fork_prs`](./security.md#pull-requests-from-forks) set to `true`; Claude then pushes to a `pr-N` branch in your repository, and the fork's branch is not updated. [Keep the `pr-N` branch out of CI that holds secrets](./security.md#running-code-from-pull-requests)
- **Post Multiple Comments**: Claude communicates only by updating its initial comment
- **Execute Commands Outside Its Context**: Claude only has access to the repository and PR/issue context it's triggered in
- **Run Bash Commands Unchecked**: A Bash command runs only if an allow rule covers it or the safety review passes it
- **Perform Branch Operations**: Claude is instructed not to merge branches, rebase, or perform other git operations beyond pushing commits
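
The sketch below shows how allow rules, the safety review, and the permission mode combine for a Bash command. It is a simplified model, not the real permission engine. The `may_run_bash` name and the `rule_covers` and `safety_review` callbacks are made up for illustration.

```python
from typing import Callable


def may_run_bash(
    command: str,
    rule_covers: Callable[[str], bool],
    mode: str,
    safety_review: Callable[[str], bool],
) -> bool:
    """Hypothetical check for whether a Bash command is allowed to run."""
    # A matching allow rule is enough in either mode.
    if rule_covers(command):
        return True

    # Auto mode (the default) falls back to the safety review.
    if mode == "auto":
        return safety_review(command)

    # With acceptEdits, most Bash commands are denied unless allowed.
    return False
```

With `--allowedTools "Bash(npm:*)"`, a command that the rule doesn't cover can run in auto mode if the review passes it, but under `acceptEdits` most such commands are denied.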

## How It Works

1. **Trigger Detection**: Listens for comments containing the trigger phrase (default: `@claude`) or for an issue being assigned to a specific user
2. **Context Gathering**: Analyzes the PR or issue, its comments, and any code changes
3. **Smart Responses**: Either answers questions or implements changes
4. **Branch Management**: Creates new PRs for human authors, pushes directly for Claude's own PRs
5. **Communication**: Posts updates at every step to keep you informed
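
As a rough illustration of the trigger detection step, the sketch below checks the two conditions: a comment containing the phrase, or an issue assigned to a specific user. The event dictionary shape and the `is_triggered` name are made up for this sketch.

```python
from typing import Optional


def is_triggered(
    event: dict,
    trigger_phrase: str = "@claude",
    assignee_trigger: Optional[str] = None,
) -> bool:
    """Hypothetical trigger check over a simplified event shape."""
    if event["type"] == "comment":
        return trigger_phrase in event["body"]

    if event["type"] == "assigned":
        # The issue must be assigned to the specific user.
        return assignee_trigger is not None and event["assignee"] == assignee_trigger

    return False
```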

This action is built on top of [`anthropics/claude-code-base-action`](https://github.com/anthropics/claude-code-base-action).
