# Cloud Providers

You can authenticate with Claude using any of these four methods:

1. Direct Anthropic API (default)
2. Amazon Bedrock with OIDC authentication
3. Google Vertex AI with OIDC authentication
4. Microsoft Foundry with OIDC authentication

For detailed Amazon Bedrock and Google Vertex AI setup instructions, see the [official documentation](https://code.claude.com/docs/en/github-actions#using-with-amazon-bedrock-and-google-cloud).

**Note**:

- Amazon Bedrock, Google Vertex AI, and Microsoft Foundry use OIDC authentication exclusively
- Amazon Bedrock automatically uses cross-region inference profiles for certain models
- To use a model through a cross-region inference profile, you must request and be granted access to that Claude model in every region the profile routes to
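
One way to find out which regions a profile routes to is to ask Bedrock directly. The step below is a minimal sketch, assuming AWS credentials were configured in an earlier step, the assumed role is allowed to call `bedrock:GetInferenceProfile`, and the profile ID is stored in a hypothetical repository variable named `BEDROCK_INFERENCE_PROFILE_ID`.

```yaml
# Assumes an earlier step configured AWS credentials and a default region
- name: List regions used by the inference profile
  shell: bash
  env:
    # Hypothetical repository variable holding the inference profile ID
    PROFILE_ID: ${{ vars.BEDROCK_INFERENCE_PROFILE_ID }}
  run: |
    # Each model ARN has the form arn:aws:bedrock:<region>::foundation-model/<id>,
    # so the fourth colon-separated field is the region
    aws bedrock get-inference-profile \
      --inference-profile-identifier "$PROFILE_ID" \
      --query 'models[].modelArn' \
      --output text | tr '\t' '\n' | cut -d: -f4 | sort -u
```

Each region printed is one where model access needs to be granted.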

## Model Configuration

Model names differ by provider. Pass the name your provider expects with the `--model` flag in `claude_args`:

```yaml
# For direct Anthropic API (default)
- uses: anthropics/claude-code-action@v1
  with:
    anthropic_api_key: ${{ secrets.ANTHROPIC_API_KEY }}
    # ... other inputs

# For Amazon Bedrock with OIDC
- uses: anthropics/claude-code-action@v1
  with:
    use_bedrock: "true"
    claude_args: |
      --model anthropic.claude-4-0-sonnet-20250805-v1:0
    # ... other inputs

# For Google Vertex AI with OIDC
- uses: anthropics/claude-code-action@v1
  with:
    use_vertex: "true"
    claude_args: |
      --model claude-4-0-sonnet@20250805
    # ... other inputs

# For Microsoft Foundry with OIDC
- uses: anthropics/claude-code-action@v1
  with:
    use_foundry: "true"
    claude_args: |
      --model claude-sonnet-4-5
    # ... other inputs
```
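
Because the model name is tied to the provider, it can help to keep it out of the workflow file. This is a small sketch, assuming a hypothetical repository variable named `CLAUDE_MODEL` that holds a model name in your provider's format (Bedrock in this case).

```yaml
- uses: anthropics/claude-code-action@v1
  with:
    use_bedrock: "true"
    # CLAUDE_MODEL is a hypothetical repository variable; its value must use
    # the naming format of the provider enabled above
    claude_args: |
      --model ${{ vars.CLAUDE_MODEL }}
```

With this layout, switching models only requires updating the variable.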

## OIDC Authentication for Cloud Providers

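Amazon Bedrock, Google Vertex AI, and Microsoft Foundry all authenticate through OIDC. The job needs the `id-token: write` permission, which must be set at the job or workflow level because GitHub Actions does not accept `permissions` on an individual step.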

```yaml
# For Amazon Bedrock with OIDC (place both keys inside a job definition)
permissions:
  id-token: write # Required for OIDC

steps:
  - name: Configure AWS Credentials (OIDC)
    uses: aws-actions/configure-aws-credentials@v4
    with:
      role-to-assume: ${{ secrets.AWS_ROLE_TO_ASSUME }}
      aws-region: us-west-2

  - name: Generate GitHub App token
    id: app-token
    uses: actions/create-github-app-token@v2
    with:
      app-id: ${{ secrets.APP_ID }}
      private-key: ${{ secrets.APP_PRIVATE_KEY }}

  - uses: anthropics/claude-code-action@v1
    with:
      github_token: ${{ steps.app-token.outputs.token }} # Token from the previous step
      use_bedrock: "true"
      claude_args: |
        --model anthropic.claude-4-0-sonnet-20250805-v1:0
      # ... other inputs
```
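
To show where these pieces sit in a complete file, here is a minimal workflow sketch for Bedrock. The workflow name, job name, `issue_comment` trigger, `@claude` filter, runner, and checkout step are assumptions for illustration; adjust them to your repository.

```yaml
name: Claude (Bedrock) # Hypothetical workflow name

on:
  issue_comment: # Assumed trigger
    types: [created]

jobs:
  claude: # Hypothetical job name
    # Assumed filter: only run when a comment mentions @claude
    if: contains(github.event.comment.body, '@claude')
    runs-on: ubuntu-latest
    permissions:
      id-token: write # Required for OIDC
      contents: read # Unlisted permissions default to none once this block is set
    steps:
      - name: Generate GitHub App token
        id: app-token
        uses: actions/create-github-app-token@v2
        with:
          app-id: ${{ secrets.APP_ID }}
          private-key: ${{ secrets.APP_PRIVATE_KEY }}

      # Check out with the App token so git operations use the App identity
      - uses: actions/checkout@v4
        with:
          token: ${{ steps.app-token.outputs.token }}

      - name: Configure AWS Credentials (OIDC)
        uses: aws-actions/configure-aws-credentials@v4
        with:
          role-to-assume: ${{ secrets.AWS_ROLE_TO_ASSUME }}
          aws-region: us-west-2

      - uses: anthropics/claude-code-action@v1
        with:
          github_token: ${{ steps.app-token.outputs.token }}
          use_bedrock: "true"
          claude_args: |
            --model anthropic.claude-4-0-sonnet-20250805-v1:0
```

Setting `permissions` on the job rather than the workflow keeps the ability to request an OIDC token limited to the job that needs it.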

```yaml
# For Google Vertex AI with OIDC (place both keys inside a job definition)
permissions:
  id-token: write # Required for OIDC

steps:
  - name: Authenticate to Google Cloud
    uses: google-github-actions/auth@v2
    with:
      workload_identity_provider: ${{ secrets.GCP_WORKLOAD_IDENTITY_PROVIDER }}
      service_account: ${{ secrets.GCP_SERVICE_ACCOUNT }}

  - name: Generate GitHub App token
    id: app-token
    uses: actions/create-github-app-token@v2
    with:
      app-id: ${{ secrets.APP_ID }}
      private-key: ${{ secrets.APP_PRIVATE_KEY }}

  - uses: anthropics/claude-code-action@v1
    with:
      github_token: ${{ steps.app-token.outputs.token }} # Token from the previous step
      use_vertex: "true"
      claude_args: |
        --model claude-4-0-sonnet@20250805
      # ... other inputs
```
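
Vertex AI requests also target a specific project and region. The step below is a sketch of how those might be supplied, assuming Claude Code reads the `ANTHROPIC_VERTEX_PROJECT_ID` and `CLOUD_ML_REGION` environment variables (confirm against the official documentation) and that `GCP_PROJECT_ID` and `GCP_REGION` are hypothetical repository variables you define.

```yaml
# Assumes the Google Cloud authentication step has already run
- uses: anthropics/claude-code-action@v1
  with:
    use_vertex: "true"
    claude_args: |
      --model claude-4-0-sonnet@20250805
  env:
    # Assumed environment variable names; the values come from hypothetical
    # repository variables
    ANTHROPIC_VERTEX_PROJECT_ID: ${{ vars.GCP_PROJECT_ID }}
    CLOUD_ML_REGION: ${{ vars.GCP_REGION }}
```

The chosen region has to be one where the model is available to your project.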

```yaml
# For Microsoft Foundry with OIDC (place both keys inside a job definition)
permissions:
  id-token: write # Required for OIDC

steps:
  - name: Authenticate to Azure
    uses: azure/login@v2
    with:
      client-id: ${{ secrets.AZURE_CLIENT_ID }}
      tenant-id: ${{ secrets.AZURE_TENANT_ID }}
      subscription-id: ${{ secrets.AZURE_SUBSCRIPTION_ID }}

  - name: Generate GitHub App token
    id: app-token
    uses: actions/create-github-app-token@v2
    with:
      app-id: ${{ secrets.APP_ID }}
      private-key: ${{ secrets.APP_PRIVATE_KEY }}

  - uses: anthropics/claude-code-action@v1
    with:
      github_token: ${{ steps.app-token.outputs.token }} # Token from the previous step
      use_foundry: "true"
      claude_args: |
        --model claude-sonnet-4-5
      # ... other inputs
    env:
      # Replace my-resource with the name of your Foundry resource
      ANTHROPIC_FOUNDRY_BASE_URL: https://my-resource.services.ai.azure.com
```
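
Azure matches the subject of the GitHub OIDC token against a federated credential. When a job references a GitHub environment, that subject takes the form `repo:<owner>/<repo>:environment:<name>`, which stays the same across branches. The job below is a minimal sketch of that setup; the job name, the `claude` environment, the runner, the checkout step, and the `FOUNDRY_BASE_URL` variable are hypothetical.

```yaml
jobs:
  claude: # Hypothetical job name
    runs-on: ubuntu-latest
    # Hypothetical environment; the federated credential in Azure would use
    # the subject repo:<owner>/<repo>:environment:claude
    environment: claude
    permissions:
      id-token: write # Required for OIDC
      contents: read # Lets the checkout step read the repository
    steps:
      - uses: actions/checkout@v4

      - name: Authenticate to Azure
        uses: azure/login@v2
        with:
          client-id: ${{ secrets.AZURE_CLIENT_ID }}
          tenant-id: ${{ secrets.AZURE_TENANT_ID }}
          subscription-id: ${{ secrets.AZURE_SUBSCRIPTION_ID }}

      - name: Generate GitHub App token
        id: app-token
        uses: actions/create-github-app-token@v2
        with:
          app-id: ${{ secrets.APP_ID }}
          private-key: ${{ secrets.APP_PRIVATE_KEY }}

      - uses: anthropics/claude-code-action@v1
        with:
          github_token: ${{ steps.app-token.outputs.token }}
          use_foundry: "true"
          claude_args: |
            --model claude-sonnet-4-5
        env:
          # Hypothetical variable holding your Foundry resource URL
          ANTHROPIC_FOUNDRY_BASE_URL: ${{ vars.FOUNDRY_BASE_URL }}
```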

## Microsoft Foundry Setup

For detailed setup instructions for Microsoft Foundry, see the [official documentation](https://docs.anthropic.com/en/docs/claude-code/microsoft-foundry).
