# Experimental Features

**Note:** Experimental features are considered unstable and not supported for production use. They may change or be removed at any time.

## Automatic Mode Detection

The action selects its execution mode from the workflow inputs and the triggering event, so you do not need to configure a mode manually.

### Interactive Mode (Tag Mode)

Activated when no `prompt` input is provided and the action detects an `@claude` mention, an issue assignment, or a label.

- **Triggers**: `@claude` mentions in comments, assigning an issue to the claude user, applying a label
- **Features**: Tracking comments with progress checkboxes, full implementation capabilities
- **Use case**: Interactive code assistance, Q&A, and implementation requests

```yaml
- uses: anthropics/claude-code-action@v1
  with:
    anthropic_api_key: ${{ secrets.ANTHROPIC_API_KEY }}
    # No prompt needed - responds to @claude mentions
```
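
The step only runs if the workflow subscribes to the events behind these triggers. Here is a minimal sketch of a complete workflow. The workflow and job names are hypothetical. The permission set, the `actions/checkout` step, and the `assignee_trigger` and `label_trigger` inputs and their values are assumptions to verify against the action's input reference.

```yaml
name: Claude interactive # hypothetical workflow name

on:
  issue_comment:
    types: [created] # comments on issues and PR conversations
  pull_request_review_comment:
    types: [created] # inline review comments
  issues:
    types: [assigned, labeled] # assignment and label triggers

jobs:
  claude: # hypothetical job name
    runs-on: ubuntu-latest
    # Assumption: permissions for pushing changes and posting comments
    permissions:
      contents: write
      pull-requests: write
      issues: write
      id-token: write
    steps:
      - uses: actions/checkout@v4
      - uses: anthropics/claude-code-action@v1
        with:
          anthropic_api_key: ${{ secrets.ANTHROPIC_API_KEY }}
          # Assumption: input names and values for the non-mention triggers
          assignee_trigger: "claude"
          label_trigger: "claude"
          # No prompt, so a matching trigger runs in tag mode
```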

### Automation Mode (Agent Mode)

Automatically activated when you provide a `prompt` input.

- **Triggers**: Any GitHub event when `prompt` input is provided
- **Features**: Direct execution without requiring `@claude` mentions, streamlined for automation
- **Use case**: Automated PR reviews, scheduled tasks, workflow automation

```yaml
- uses: anthropics/claude-code-action@v1
  with:
    anthropic_api_key: ${{ secrets.ANTHROPIC_API_KEY }}
    prompt: |
      Check for outdated dependencies and create an issue if any are found.
    # Automatically runs in agent mode when prompt is provided
```
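
As an illustration of the scheduled-task use case, this sketch runs the same prompt once a week. It assumes an npm project and assumes that Claude needs explicit permission to run shell commands. The workflow and job names, cron schedule, permission set, checkout step, and `--allowedTools` list are illustrative and should be adapted to your repository.

```yaml
name: Dependency check # hypothetical workflow name

on:
  schedule:
    - cron: "0 9 * * 1" # Mondays at 09:00 UTC
  workflow_dispatch: # also allow manual runs

jobs:
  check-dependencies: # hypothetical job name
    runs-on: ubuntu-latest
    # Assumption: read the code, create issues
    permissions:
      contents: read
      issues: write
      id-token: write
    steps:
      - uses: actions/checkout@v4
      - uses: anthropics/claude-code-action@v1
        with:
          anthropic_api_key: ${{ secrets.ANTHROPIC_API_KEY }}
          prompt: |
            Check for outdated dependencies and create an issue if any are found.
          # Assumption: an npm project; allow only the commands the task needs
          claude_args: |
            --allowedTools "Bash(npm outdated:*),Bash(gh issue create:*)"
```

A scheduled run has no comment to mention Claude in, so `prompt` is what tells the action what to do.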

### How It Works

The action checks these conditions in order to determine the mode:

1. **If `prompt` is provided** → Runs in **agent mode** for automation
2. **If there is no `prompt` but a trigger matches (`@claude` mention, issue assignment, or label)** → Runs in **tag mode** for interaction
3. **If neither applies** → No action is taken

Because the mode follows from `prompt` and the triggering event, your workflows do not need a separate mode setting.
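
The three rules can be seen side by side in one workflow. In this sketch the workflow and job names, permission sets, and checkout steps are assumptions. The `if` conditions are ordinary GitHub Actions expressions added for illustration, not the action's own detection code.

```yaml
name: Claude modes # hypothetical workflow name

on:
  pull_request:
    types: [opened]
  issue_comment:
    types: [created]

jobs:
  review: # hypothetical job name; rule 1: prompt is set, so agent mode
    if: github.event_name == 'pull_request'
    runs-on: ubuntu-latest
    permissions: # assumed permission set
      contents: read
      pull-requests: write
      id-token: write
    steps:
      - uses: actions/checkout@v4
      - uses: anthropics/claude-code-action@v1
        with:
          anthropic_api_key: ${{ secrets.ANTHROPIC_API_KEY }}
          prompt: "Review this PR"

  respond: # hypothetical job name; rule 2: no prompt plus a mention, so tag mode
    # Rule 3: comments without a mention skip this job
    if: github.event_name == 'issue_comment' && contains(github.event.comment.body, '@claude')
    runs-on: ubuntu-latest
    permissions: # assumed permission set
      contents: write
      pull-requests: write
      issues: write
      id-token: write
    steps:
      - uses: actions/checkout@v4
      - uses: anthropics/claude-code-action@v1
        with:
          anthropic_api_key: ${{ secrets.ANTHROPIC_API_KEY }}
```

The `contains` check is optional, since the action takes no action without a trigger. Keeping it avoids starting a runner for comments that would be ignored anyway.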

### Advanced Mode Control

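For specialized use cases, you can fine-tune behavior by passing arguments through `claude_args`. This example runs in agent mode because `prompt` is set, limits the run to 20 turns, and sets a custom system prompt: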

```yaml
- uses: anthropics/claude-code-action@v1
  with:
    prompt: "Review this PR"
    claude_args: |
      --max-turns 20
      --system-prompt "You are a code review specialist"
    anthropic_api_key: ${{ secrets.ANTHROPIC_API_KEY }}
```
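
Since the detection rules depend on `prompt` and the trigger rather than on `claude_args`, the same kind of tuning should carry over to tag mode. This is a minimal sketch, assuming `claude_args` is honored in both modes; the turn limit is an illustrative value.

```yaml
- uses: anthropics/claude-code-action@v1
  with:
    anthropic_api_key: ${{ secrets.ANTHROPIC_API_KEY }}
    # No prompt, so @claude mentions still run in tag mode
    # Assumption: claude_args also applies in tag mode; 10 is an example limit
    claude_args: |
      --max-turns 10
```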
