# Frequently Asked Questions (FAQ)

This FAQ addresses common questions and gotchas when using the Claude Code GitHub Action.

## Triggering and Authentication

### Why doesn't tagging @claude from my automated workflow work?

The `github-actions` user cannot trigger subsequent GitHub Actions workflows. This is a GitHub security feature that prevents infinite loops. To work around it, post the issue or PR comment from your workflow with a Personal Access Token (PAT), which acts as a regular user, or with a separate app token of your own, instead of the `GITHUB_TOKEN` generated for your workflow.
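
A minimal sketch of a workflow that posts the mention with a PAT, assuming a GitHub-hosted runner with the `gh` CLI preinstalled. The secret name `CLAUDE_TRIGGER_PAT`, the job name, and the trigger event are hypothetical choices for illustration:

```yaml
on:
  pull_request:
    types: [opened] # Assumption: ask for a review when a PR is opened

jobs:
  ask-claude: # Hypothetical job name
    runs-on: ubuntu-latest
    steps:
      - name: Mention Claude using a PAT
        env:
          # Hypothetical secret holding your PAT; gh authenticates with GH_TOKEN
          GH_TOKEN: ${{ secrets.CLAUDE_TRIGGER_PAT }}
          PR_URL: ${{ github.event.pull_request.html_url }}
        run: gh pr comment "$PR_URL" --body "@claude please review this PR"
```

The comment is authored by the PAT's owner, so that user needs write access to the repository for the mention to trigger Claude.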

### Why does Claude say I don't have permission to trigger it?

Only users with **write permissions** to the repository can trigger Claude. This is a security feature to prevent unauthorized use. Make sure the user commenting has at least write access to the repository.
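
To see what access GitHub reports for the user who triggered a run, you could add a temporary debugging step like this sketch. It assumes the `gh` CLI is available on the runner and calls GitHub's collaborator permission endpoint directly; it is not necessarily the check the action itself performs:

```yaml
- name: Print the permission level of the triggering user
  env:
    GH_TOKEN: ${{ github.token }} # Assumption: the workflow token can read collaborator permissions
  # GITHUB_REPOSITORY and GITHUB_ACTOR are default GitHub Actions variables
  run: gh api "repos/$GITHUB_REPOSITORY/collaborators/$GITHUB_ACTOR/permission" --jq .permission
```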

### Why can't I assign @claude to an issue on my repository?

In a public repository, you should be able to assign issues to Claude without any extra setup. In a private organization repository, you can only assign issues to users in your own organization, and Claude isn't one of them. In that case, you'll need to create a custom user to assign instead.
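
A sketch of wiring up such a custom user, assuming your version of the action supports an `assignee_trigger` input (check the action's input list to confirm). The username `claude-helper` is hypothetical:

```yaml
# Assumes the workflow runs on `issues` events with type `assigned`
- uses: anthropics/claude-code-action@v1
  with:
    anthropic_api_key: ${{ secrets.ANTHROPIC_API_KEY }}
    # Assumed input; hypothetical user that belongs to your organization
    assignee_trigger: "claude-helper"
```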

### Why am I getting OIDC authentication errors?

If you're using the default GitHub App authentication, you must add the `id-token: write` permission to your workflow:

```yaml
permissions:
  contents: read
  id-token: write # Required for OIDC authentication
```

The Claude GitHub App needs the OIDC token to function. If you'd rather not use the GitHub App, you can instead pass a `github_token` input to the action for Claude to operate with. See the [Claude Code permissions documentation][perms] for more.
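
One way to supply `github_token` is to mint it from your own GitHub App. This is a sketch assuming the `actions/create-github-app-token` action at `v2`; the `APP_ID` variable and `APP_PRIVATE_KEY` secret are hypothetical names:

```yaml
- name: Generate a token from your own GitHub App
  id: app-token
  uses: actions/create-github-app-token@v2 # Assumed version
  with:
    app-id: ${{ vars.APP_ID }} # Hypothetical repository variable
    private-key: ${{ secrets.APP_PRIVATE_KEY }} # Hypothetical secret

- uses: anthropics/claude-code-action@v1
  with:
    anthropic_api_key: ${{ secrets.ANTHROPIC_API_KEY }}
    # Claude operates with this token instead of the Claude GitHub App
    github_token: ${{ steps.app-token.outputs.token }}
```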

### Why am I getting '403 Resource not accessible by integration' errors?

This error occurs when the action tries to fetch the authenticated user's information using a GitHub App installation token. These tokens have limited scope and cannot call the `/user` endpoint, so GitHub responds with a 403.

**Solution**: The action now includes `bot_id` and `bot_name` inputs that default to Claude's bot credentials. This avoids the need to fetch user information from the API.

For the default claude[bot]:

```yaml
- uses: anthropics/claude-code-action@v1
  with:
    anthropic_api_key: ${{ secrets.ANTHROPIC_API_KEY }}
    # bot_id and bot_name have sensible defaults, no need to specify
```

For custom bots, specify both:

```yaml
- uses: anthropics/claude-code-action@v1
  with:
    anthropic_api_key: ${{ secrets.ANTHROPIC_API_KEY }}
    bot_id: "12345678" # Your bot's GitHub user ID
    bot_name: "my-bot" # Your bot's username
```

This error typically affects only agent/automation mode workflows. Interactive workflows (with @claude mentions) avoid it because they use the comment author's information.
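
If you don't know your custom bot's numeric ID, one option is to look it up from the public `users/{username}` endpoint and pass it along. A minimal sketch, assuming the `gh` CLI is on the runner and reusing the placeholder username `my-bot`; the step id `bot` is hypothetical:

```yaml
- name: Look up the bot user ID
  id: bot # Hypothetical step id
  env:
    GH_TOKEN: ${{ github.token }}
  run: |
    # Fetch the numeric ID for the placeholder username and expose it as a step output
    bot_id="$(gh api users/my-bot --jq .id)"
    echo "id=$bot_id" >> "$GITHUB_OUTPUT"

- uses: anthropics/claude-code-action@v1
  with:
    anthropic_api_key: ${{ secrets.ANTHROPIC_API_KEY }}
    bot_id: ${{ steps.bot.outputs.id }}
    bot_name: "my-bot"
```

Since the ID doesn't change, you can also run the lookup once and hardcode the result.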

## Claude's Capabilities and Limitations

### Why won't Claude update workflow files when I ask it to?

For security reasons, the GitHub App for Claude doesn't have workflow write access. This prevents Claude from modifying CI/CD configurations in ways that could have unintended consequences. We may reconsider this in the future.

### Why won't Claude rebase my branch?

Claude only creates and pushes commits. It does not merge branches, rebase, force push, or perform other destructive git operations. Specifically, Claude is configured to:

- Never push to branches other than where it was invoked (either its own branch or the PR branch)
- Never force push or perform destructive operations

This restriction is enforced in Claude's system prompt, so it applies even if you grant the underlying git tools (for example `--allowedTools "Bash(git rebase:*)"`). In that case Claude will still decline rebase requests and explain the limitation rather than running the command.

If you need to rebase, do it yourself locally (or with the Claude Code CLI outside of this action) and push the result.

### Why won't Claude create a pull request?

Claude doesn't create PRs by default. Instead, it pushes commits to a branch and provides a link to a pre-filled PR submission page. This respects your repository's branch protection rules and gives you final control over PR creation.

### Can Claude see my GitHub Actions CI results?

Yes! Claude can access GitHub Actions workflow runs, job logs, and test results on the PR where it's tagged. To enable this:

1. Add `actions: read` permission to your workflow:

   ```yaml
   permissions:
     contents: write
     pull-requests: write
     issues: write
     actions: read
     id-token: write # Required for OIDC authentication with the default GitHub App
   ```

2. Configure the action with additional permissions:
   ```yaml
   - uses: anthropics/claude-code-action@v1
     with:
       anthropic_api_key: ${{ secrets.ANTHROPIC_API_KEY }}
       additional_permissions: |
         actions: read
   ```

Claude will then be able to analyze CI failures and help debug workflow issues. You can still ask Claude in your request to run tests locally before committing, except on pull requests whose author does not have write access. For pull requests from forks, which need `allow_fork_prs: "true"`, see [Security](./security.md#running-code-from-pull-requests) for another way to get test results.

### Why does Claude only update one comment instead of creating new ones?

Claude is configured to update a single comment to avoid cluttering PR/issue discussions. All of Claude's responses, including progress updates and final results, will appear in the same comment with checkboxes showing task progress.

## Branch and Commit Behavior

### Why did Claude create a new branch when commenting on a closed PR?

Claude's branch behavior depends on the context:

- **Open PRs**: Pushes directly to the existing PR branch
- **Closed/Merged PRs**: Creates a new branch (cannot push to closed PR branches)
- **Issues**: Always creates a new branch with a timestamp

### Why are my commits shallow/missing history?

For performance, Claude uses shallow clones:

- PRs: `--depth=20` (last 20 commits)
- New branches: `--depth=1` (single commit)

If you need full history, you can configure this in your workflow before calling Claude in the `actions/checkout` step.

```
- uses: actions/checkout@v6
  depth: 0 # will fetch full repo history
```

## Configuration and Tools

### How does automatic mode detection work?

The action chooses between interactive mode and automation mode based on whether you provide a `prompt` input:

- **With `prompt` input**: Runs in automation mode - executes immediately without waiting for @claude mentions
- **Without `prompt` input**: Runs in interactive mode - waits for @claude mentions in comments

This automatic detection eliminates the need to manually configure modes.

Example:

```yaml
# Automation mode - runs automatically
prompt: "Review this PR for security vulnerabilities"

# Interactive mode - waits for @claude mention
# (no prompt provided)
```
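
As a fuller sketch, the workflow below runs both modes side by side. The trigger events, job names, and permission set are assumptions for illustration; only the presence or absence of `prompt` selects the mode:

```yaml
on: # Assumed triggers
  pull_request:
    types: [opened]
  issue_comment:
    types: [created]

permissions: # Assumed permission set; trim it to what you need
  contents: write
  pull-requests: write
  issues: write
  id-token: write

jobs:
  automated-review: # Hypothetical job name
    if: github.event_name == 'pull_request'
    runs-on: ubuntu-latest
    steps:
      - uses: actions/checkout@v6
      - uses: anthropics/claude-code-action@v1
        with:
          anthropic_api_key: ${{ secrets.ANTHROPIC_API_KEY }}
          # prompt is set, so this runs in automation mode
          prompt: "Review this PR for security vulnerabilities"

  respond-to-mentions: # Hypothetical job name
    if: github.event_name == 'issue_comment'
    runs-on: ubuntu-latest
    steps:
      - uses: actions/checkout@v6
      - uses: anthropics/claude-code-action@v1
        with:
          # No prompt, so this runs in interactive mode and waits for @claude
          anthropic_api_key: ${{ secrets.ANTHROPIC_API_KEY }}
```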

### What happened to `direct_prompt` and `custom_instructions`?

**These inputs are deprecated in v1.0:**

- **`direct_prompt`** → Use `prompt` instead
- **`custom_instructions`** → Use `claude_args` with `--append-system-prompt` (appends to the default system prompt, matching v0 behavior; `--system-prompt` replaces it entirely)

Migration examples:

```yaml
# Old (v0.x)
direct_prompt: "Review this PR"
custom_instructions: "Focus on security"

# New (v1.0)
prompt: "Review this PR"
claude_args: |
  --append-system-prompt "Focus on security"
```

### Why doesn't Claude execute my bash commands?

In [auto mode](./usage.md#permission-mode), the default, a safety review decides whether to run any Bash command that no allow rule covers, and it can block yours. With `--permission-mode acceptEdits` or `default`, most Bash commands are denied unless explicitly allowed. To allow individual Bash commands, use `claude_args`:

```yaml
# Allows npm and git commands without asking
claude_args: |
  --allowedTools "Bash(npm:*),Bash(git:*)"
```
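
For a tighter setup, you could combine a stricter permission mode with narrower command prefixes. A sketch, assuming an npm project; the specific commands allowed here are illustrative choices:

```yaml
- uses: anthropics/claude-code-action@v1
  with:
    anthropic_api_key: ${{ secrets.ANTHROPIC_API_KEY }}
    # Assumption: installing dependencies, testing, and diffing is all Claude needs
    claude_args: |
      --permission-mode acceptEdits
      --allowedTools "Bash(npm ci:*),Bash(npm test:*),Bash(git diff:*)"
```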

### Can Claude work across multiple repositories?

No, Claude's GitHub App token is sandboxed to the current repository and cannot push to any other. Claude can read public repositories, but only if you configure it with tools that allow it to do so.
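
For example, one possible configuration is to let Claude clone public repositories with git. This is a sketch; the choice of `git clone` as the tool is an assumption, and other read-only tools could work as well:

```yaml
- uses: anthropics/claude-code-action@v1
  with:
    anthropic_api_key: ${{ secrets.ANTHROPIC_API_KEY }}
    # Assumption: cloning is enough for Claude to read a public repository
    claude_args: |
      --allowedTools "Bash(git clone:*)"
```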

### Why aren't comments posted as claude[bot]?

Comments appear as claude[bot] when the action uses its built-in authentication. However, if you provide a `github_token` in your workflow, the action will use that token's authentication instead, causing comments to appear under a different username.

**Solution**: Remove `github_token` from your workflow file unless you're using a custom GitHub App.

**Note**: The `use_sticky_comment` feature only works with claude[bot] authentication. If you're using a custom `github_token`, sticky comments won't update properly since they expect the claude[bot] username.
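
A minimal sketch of a step that keeps the built-in authentication so sticky comments can update, assuming `use_sticky_comment` takes a quoted boolean like `allow_fork_prs` does:

```yaml
- uses: anthropics/claude-code-action@v1
  with:
    anthropic_api_key: ${{ secrets.ANTHROPIC_API_KEY }}
    use_sticky_comment: "true" # Assumed value format
    # No github_token here, so comments are posted as claude[bot]
```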

## MCP Servers and Extended Functionality

### What MCP servers are available by default?

Claude Code Action automatically configures two MCP servers:

1. **GitHub MCP server**: For GitHub API operations
2. **File operations server**: For advanced file manipulation

However, tools from these servers still need to be explicitly allowed via `claude_args` with `--allowedTools`.
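
A sketch of allowing individual MCP tools, using the `mcp__<server>__<tool>` naming convention:

```yaml
# Two tools from the GitHub server
claude_args: |
  --allowedTools "mcp__github__list_commits,mcp__github__list_issues"
```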

## Troubleshooting

### How can I debug what Claude is doing?

Check the GitHub Actions log of Claude's run for the full execution trace.

### Why can't I trigger Claude with `@claude-mention` or `claude!`?

The trigger uses word boundaries, so `@claude` must be a complete word. Variations like `@claude-bot`, `@claude!`, or `claude@mention` won't work unless you customize the `trigger_phrase`.
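
A minimal sketch of customizing the trigger so that `@claude-bot` is the phrase Claude responds to. The `if:` filter is an optional assumption; if your workflow already has one, it needs to match the new phrase:

```yaml
- uses: anthropics/claude-code-action@v1
  # Assumed filter for comment events; keep it in sync with trigger_phrase
  if: contains(github.event.comment.body, '@claude-bot')
  with:
    anthropic_api_key: ${{ secrets.ANTHROPIC_API_KEY }}
    trigger_phrase: "@claude-bot"
```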

### How can I use custom executables in specialized environments?

In specialized environments like Nix, NixOS, or custom container setups where you need to provide your own executables, point the action at them with the following inputs.

**Using a custom Claude Code executable:**

```yaml
- uses: anthropics/claude-code-action@v1
  with:
    anthropic_api_key: ${{ secrets.ANTHROPIC_API_KEY }}
    path_to_claude_code_executable: "/path/to/custom/claude"
    # ... other inputs
```

**Using a custom Bun executable:**

```yaml
- uses: anthropics/claude-code-action@v1
  with:
    anthropic_api_key: ${{ secrets.ANTHROPIC_API_KEY }}
    path_to_bun_executable: "/path/to/custom/bun"
    # ... other inputs
```

**Common use cases:**

- Nix/NixOS environments where packages are managed differently
- Docker containers with pre-installed executables
- Custom build environments with specific version requirements
- Debugging specific issues with particular versions

**Important notes:**

- Using an older Claude Code version may cause problems if the action uses newer features
- Using an incompatible Bun version may cause runtime errors
- The action will skip automatic installation when custom paths are provided
- Ensure the custom executables are available in your GitHub Actions environment
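
When install paths vary between environments, you can resolve them at run time instead of hardcoding them. A sketch, assuming `claude` and `bun` are already on the runner's `PATH`; the step id `locate` and its output names are hypothetical:

```yaml
- name: Locate custom executables
  id: locate # Hypothetical step id
  run: |
    # Each assignment fails the step if the executable is not on PATH
    claude_path="$(command -v claude)"
    bun_path="$(command -v bun)"
    echo "claude=$claude_path" >> "$GITHUB_OUTPUT"
    echo "bun=$bun_path" >> "$GITHUB_OUTPUT"

- uses: anthropics/claude-code-action@v1
  with:
    anthropic_api_key: ${{ secrets.ANTHROPIC_API_KEY }}
    path_to_claude_code_executable: ${{ steps.locate.outputs.claude }}
    path_to_bun_executable: ${{ steps.locate.outputs.bun }}
```

Failing early in the lookup step makes a missing executable easier to spot in the log.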

## Best Practices

1. **Always specify permissions explicitly** in your workflow file
2. **Use GitHub Secrets** for API keys - never hardcode them
3. **Be specific with tool permissions** - only enable what's necessary via `claude_args`
4. **Test in a separate branch** before using on important PRs
5. **Monitor Claude's token usage** to avoid hitting API limits
6. **Review Claude's changes** carefully before merging
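
The configuration-related practices above can be sketched in a single job. The job name, permission set, allowed command, and the `--max-turns` cap (used here as one way to bound usage) are assumptions to adapt to your project:

```yaml
jobs:
  claude: # Hypothetical job name
    runs-on: ubuntu-latest
    permissions: # Explicit permissions; assumed set
      contents: write
      pull-requests: write
      issues: write
      id-token: write
    steps:
      - uses: actions/checkout@v6
      - uses: anthropics/claude-code-action@v1
        with:
          # API key comes from GitHub Secrets, never hardcoded
          anthropic_api_key: ${{ secrets.ANTHROPIC_API_KEY }}
          # Assumptions: only tests are needed, and 10 turns is an arbitrary cap
          claude_args: |
            --allowedTools "Bash(npm test:*)"
            --max-turns 10
```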

## Getting Help

If you encounter issues not covered here:

1. Check the [GitHub Issues](https://github.com/anthropics/claude-code-action/issues)
2. Review the [example workflows](https://github.com/anthropics/claude-code-action#examples)

[perms]: https://docs.anthropic.com/en/docs/claude-code/settings#permissions
