# Migration Guide: v0.x to v1.0

This guide walks you through migrating from Claude Code Action v0.x to v1.0. The new version detects its mode automatically and consolidates configuration into fewer inputs, while remaining backward compatible for most use cases.

## Overview of Changes

### 🎯 Key Improvements in v1.0

1. **Automatic Mode Detection** - No more manual `mode` configuration
2. **Simplified Configuration** - Unified `prompt` and `claude_args` inputs
3. **Better SDK Alignment** - Options map directly to Claude Code CLI arguments through `claude_args`

### ⚠️ Breaking Changes

The following inputs have been deprecated and replaced:

| Deprecated Input      | Replacement                           | Notes                                                                               |
| --------------------- | ------------------------------------- | ----------------------------------------------------------------------------------- |
| `mode`                | Auto-detected                         | Action automatically chooses based on context                                       |
| `direct_prompt`       | `prompt`                              | Drop-in replacement; add repository and PR context for PR reviews                   |
| `override_prompt`     | `prompt`                              | Use GitHub context variables instead                                                |
| `custom_instructions` | `claude_args: --append-system-prompt` | Appends to the default prompt (v0 behavior); `--system-prompt` replaces it entirely |
| `max_turns`           | `claude_args: --max-turns`            | Use CLI format                                                                      |
| `model`               | `claude_args: --model`                | Specify via CLI                                                                     |
| `allowed_tools`       | `claude_args: --allowedTools`         | Use CLI format                                                                      |
| `disallowed_tools`    | `claude_args: --disallowedTools`      | Use CLI format                                                                      |
| `claude_env`          | `settings` with env object            | Use settings JSON                                                                   |
| `mcp_config`          | `claude_args: --mcp-config`           | Pass MCP config via CLI arguments                                                   |
| `timeout_minutes`     | Use GitHub Actions `timeout-minutes`  | Configure at job level instead of input level                                       |

## Migration Examples

### Basic Interactive Workflow (@claude mentions)

**Before (v0.x):**

```yaml
- uses: anthropics/claude-code-action@beta
  with:
    mode: "tag"
    anthropic_api_key: ${{ secrets.ANTHROPIC_API_KEY }}
    custom_instructions: "Follow our coding standards"
    max_turns: "10"
    allowed_tools: "Edit,Read,Write"
```

**After (v1.0):**

```yaml
- uses: anthropics/claude-code-action@v1
  with:
    anthropic_api_key: ${{ secrets.ANTHROPIC_API_KEY }}
    claude_args: |
      --max-turns 10
      --append-system-prompt "Follow our coding standards"
      --allowedTools Edit,Read,Write
```
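
The migrated step still needs a trigger and permissions around it. Here is a minimal sketch of a complete workflow. The workflow name, job name, event list, `if:` filter, checkout step, and `permissions` block are assumptions to adjust for your repository.

```yaml
name: Claude interactive # Hypothetical name

on:
  issue_comment:
    types: [created]
  pull_request_review_comment:
    types: [created]

jobs:
  claude:
    # Assumed filter: skip the job when the comment has no mention
    if: contains(github.event.comment.body, '@claude')
    runs-on: ubuntu-latest
    # Assumed permission set; narrow it to what your workflow needs
    permissions:
      contents: write
      pull-requests: write
      issues: write
      id-token: write
    steps:
      - uses: actions/checkout@v4
      - uses: anthropics/claude-code-action@v1
        with:
          # No `prompt` input, so the mention selects interactive mode
          anthropic_api_key: ${{ secrets.ANTHROPIC_API_KEY }}
          claude_args: |
            --max-turns 10
            --append-system-prompt "Follow our coding standards"
            --allowedTools Edit,Read,Write
```

The `if:` filter avoids starting a runner for comments the action would ignore anyway.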

### Automation Workflow

**Before (v0.x):**

```yaml
- uses: anthropics/claude-code-action@beta
  with:
    mode: "agent"
    direct_prompt: "Review this PR for security issues"
    anthropic_api_key: ${{ secrets.ANTHROPIC_API_KEY }}
    model: "claude-3-5-sonnet-20241022"
    allowed_tools: "Edit,Read,Write"
```

**After (v1.0):**

```yaml
- uses: anthropics/claude-code-action@v1
  with:
    prompt: |
      REPO: ${{ github.repository }}
      PR NUMBER: ${{ github.event.pull_request.number }}

      Review this PR for security issues
    anthropic_api_key: ${{ secrets.ANTHROPIC_API_KEY }}
    claude_args: |
      --model claude-4-0-sonnet-20250805
      --allowedTools Edit,Read,Write
```

> **⚠️ Important**: For PR reviews, always include the repository and PR context in your prompt. This ensures Claude knows which PR to review.
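
The `PR NUMBER:` line is only filled in when the triggering event carries a pull request payload. This is a minimal sketch of a review workflow on `pull_request`. The names, permissions, and the `Bash(gh ...)` tool patterns are assumptions, so check the tool syntax against your Claude Code CLI version.

```yaml
name: Claude security review # Hypothetical name

on:
  pull_request:
    types: [opened, synchronize]

jobs:
  review:
    runs-on: ubuntu-latest
    # Assumed permission set for reading code and commenting on the PR
    permissions:
      contents: read
      pull-requests: write
      id-token: write
    steps:
      - uses: actions/checkout@v4
      - uses: anthropics/claude-code-action@v1
        with:
          anthropic_api_key: ${{ secrets.ANTHROPIC_API_KEY }}
          prompt: |
            REPO: ${{ github.repository }}
            PR NUMBER: ${{ github.event.pull_request.number }}

            Review this PR for security issues and post your findings as a PR comment.
          # Assumed tool patterns: read files, view the diff, post a comment
          claude_args: |
            --allowedTools "Read,Bash(gh pr diff:*),Bash(gh pr comment:*)"
```

On `issue_comment` events the number lives at `github.event.issue.number` instead.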

### Automation with Progress Tracking (New in v1.0)

**Missing the tracking comments from v0.x agent mode?** The new `track_progress` input brings them back.

To reduce noise, v1.0 automation mode (triggered by the `prompt` input) doesn't create tracking comments by default. If you need progress visibility, set `track_progress: true`:

**Before (v0.x with tracking):**

```yaml
- uses: anthropics/claude-code-action@beta
  with:
    mode: "agent"
    direct_prompt: "Review this PR for security issues"
    anthropic_api_key: ${{ secrets.ANTHROPIC_API_KEY }}
```

**After (v1.0 with tracking):**

```yaml
- uses: anthropics/claude-code-action@v1
  with:
    track_progress: true # Forces tag (interactive) mode with tracking comments
    prompt: |
      REPO: ${{ github.repository }}
      PR NUMBER: ${{ github.event.pull_request.number }}

      Review this PR for security issues
    anthropic_api_key: ${{ secrets.ANTHROPIC_API_KEY }}
```

#### Benefits of `track_progress`

1. **Preserves GitHub Context**: Automatically includes all PR/issue details, comments, and attachments
2. **Brings Back Tracking Comments**: Creates progress indicators just like v0.x agent mode
3. **Works with Custom Prompts**: Injects your `prompt` as custom instructions alongside the GitHub context

#### Supported Events for `track_progress`

The `track_progress` input only works with these GitHub events:

**Pull Request Events:**

- `opened` - New PR created
- `synchronize` - PR updated with new commits
- `ready_for_review` - Draft PR marked as ready
- `reopened` - Previously closed PR reopened

**Issue Events:**

- `opened` - New issue created
- `edited` - Issue title or body modified
- `labeled` - Label added to issue
- `assigned` - Issue assigned to user
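
One way to stay within these lists is to spell out the activity types in the `on:` block. The sketch below assumes the events are `pull_request` and `issues`. The workflow name, prompt text, `NUMBER:` label, and permissions are illustrative.

```yaml
name: Claude tracked review # Hypothetical name

on:
  pull_request:
    types: [opened, synchronize, ready_for_review, reopened]
  issues:
    types: [opened, edited] # Subset of the supported issue types

jobs:
  tracked:
    runs-on: ubuntu-latest
    # Assumed permission set for writing tracking comments
    permissions:
      contents: read
      pull-requests: write
      issues: write
      id-token: write
    steps:
      - uses: actions/checkout@v4
      - uses: anthropics/claude-code-action@v1
        with:
          anthropic_api_key: ${{ secrets.ANTHROPIC_API_KEY }}
          track_progress: true
          # Uses the PR number when present, otherwise the issue number
          prompt: |
            REPO: ${{ github.repository }}
            NUMBER: ${{ github.event.pull_request.number || github.event.issue.number }}

            Summarize the change or request and flag any risks.
```

Listing `types` matters most for `issues`: without it, GitHub runs the workflow for every issue activity type, including unsupported ones such as `closed`.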

> **Note**: When `track_progress` and a `prompt` are both set, `labeled` issue events require the label to match `label_trigger` (default `claude`), and `assigned` issue events require the assignee to match `assignee_trigger` if you set one. To use another label, set `label_trigger` to that label. To filter labels in your workflow's `if:` instead, set `label_trigger: ""`, which accepts any label when a `prompt` is set.

> **Note**: Setting `track_progress: true` on an unsupported event causes an error.
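
The two label strategies can be sketched side by side. The labels `needs-triage`, `bug`, and `security`, along with the job names, prompts, and permissions, are hypothetical.

```yaml
on:
  issues:
    types: [labeled]

# Assumed permission set, shared by both jobs
permissions:
  contents: read
  issues: write
  id-token: write

jobs:
  single-label:
    runs-on: ubuntu-latest
    steps:
      - uses: actions/checkout@v4
      - uses: anthropics/claude-code-action@v1
        with:
          anthropic_api_key: ${{ secrets.ANTHROPIC_API_KEY }}
          track_progress: true
          label_trigger: "needs-triage" # Hypothetical label, replaces the default `claude`
          prompt: "Triage issue #${{ github.event.issue.number }}"

  several-labels:
    # Hypothetical labels; the workflow filters instead of the action
    if: github.event.label.name == 'bug' || github.event.label.name == 'security'
    runs-on: ubuntu-latest
    steps:
      - uses: actions/checkout@v4
      - uses: anthropics/claude-code-action@v1
        with:
          anthropic_api_key: ${{ secrets.ANTHROPIC_API_KEY }}
          track_progress: true
          label_trigger: "" # Accepts any label because `prompt` is set
          prompt: "Investigate issue #${{ github.event.issue.number }}"
```

Use `label_trigger` when one label is enough, and the `if:` form when several labels should start the same job.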

### Custom Template with Variables

**Before (v0.x):**

```yaml
- uses: anthropics/claude-code-action@beta
  with:
    override_prompt: |
      Analyze PR #$PR_NUMBER in $REPOSITORY
      Changed files: $CHANGED_FILES
      Focus on security vulnerabilities
```

**After (v1.0):**

```yaml
- uses: anthropics/claude-code-action@v1
  with:
    prompt: |
      REPO: ${{ github.repository }}
      PR NUMBER: ${{ github.event.pull_request.number }}

      Analyze this pull request focusing on security vulnerabilities in the changed files.

      Note: The PR branch is already checked out in the current working directory.
```

> **💡 Tip**: You can use any GitHub context variable in your prompt, but the standard `REPO:` and `PR NUMBER:` format keeps prompts consistent across workflows.
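
The `pull_request` event payload does not list changed file names, so `$CHANGED_FILES` has no one-to-one context variable. If you still want the list in your prompt, one option is to compute it with the GitHub CLI in an earlier step. In this sketch, the step id `changed` and the output name `files` are hypothetical, and `gh` is assumed to be on the runner.

```yaml
steps:
  - uses: actions/checkout@v4
  - id: changed # Hypothetical step id
    env:
      GH_TOKEN: ${{ github.token }}
      PR_NUMBER: ${{ github.event.pull_request.number }}
    run: |
      # Join the changed paths into one space-separated line
      files=$(gh pr diff "$PR_NUMBER" --repo "$GITHUB_REPOSITORY" --name-only | paste -sd ' ' -)
      echo "files=$files" >> "$GITHUB_OUTPUT"
  - uses: anthropics/claude-code-action@v1
    with:
      anthropic_api_key: ${{ secrets.ANTHROPIC_API_KEY }}
      prompt: |
        REPO: ${{ github.repository }}
        PR NUMBER: ${{ github.event.pull_request.number }}
        Changed files: ${{ steps.changed.outputs.files }}

        Focus on security vulnerabilities.
```

File names are chosen by the PR author, so treat them as untrusted text in the prompt.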

### Environment Variables

**Before (v0.x):**

```yaml
- uses: anthropics/claude-code-action@beta
  with:
    claude_env: |
      NODE_ENV: test
      CI: true
```

**After (v1.0):**

```yaml
- uses: anthropics/claude-code-action@v1
  with:
    settings: |
      {
        "env": {
          "NODE_ENV": "test",
          "CI": "true"
        }
      }
```
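
Because `settings` is JSON, a value pulled from an expression must still be valid JSON after substitution. A minimal sketch uses the GitHub Actions `toJSON()` function to quote and escape the value. `API_BASE_URL` is a hypothetical repository variable that is assumed to be set.

```yaml
- uses: anthropics/claude-code-action@v1
  with:
    anthropic_api_key: ${{ secrets.ANTHROPIC_API_KEY }}
    # API_BASE_URL is hypothetical; toJSON() supplies the surrounding quotes
    settings: |
      {
        "env": {
          "NODE_ENV": "test",
          "API_BASE_URL": ${{ toJSON(vars.API_BASE_URL) }}
        }
      }
```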

### Timeout Configuration

**Before (v0.x):**

```yaml
- uses: anthropics/claude-code-action@beta
  with:
    timeout_minutes: 30
    anthropic_api_key: ${{ secrets.ANTHROPIC_API_KEY }}
```

**After (v1.0):**

```yaml
jobs:
  claude-task:
    runs-on: ubuntu-latest
    timeout-minutes: 30 # Moved to job level
    steps:
      - uses: anthropics/claude-code-action@v1
        with:
          anthropic_api_key: ${{ secrets.ANTHROPIC_API_KEY }}
```
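
A job-level timeout covers every step, including checkout and setup. GitHub Actions also accepts `timeout-minutes` on a single step, which may be closer to what you want if only the Claude step should be limited. The 45-minute job limit and the checkout step in this sketch are assumptions.

```yaml
jobs:
  claude-task:
    runs-on: ubuntu-latest
    timeout-minutes: 45 # Assumed ceiling for the whole job
    steps:
      - uses: actions/checkout@v4
      - uses: anthropics/claude-code-action@v1
        timeout-minutes: 30 # Applies to this step only; sits outside `with:`
        with:
          anthropic_api_key: ${{ secrets.ANTHROPIC_API_KEY }}
```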

## How Mode Detection Works

The action selects its mode from your inputs and the triggering event:

1. **If `prompt` is provided** → Runs in **automation mode** (unless `track_progress: true` forces tag mode)

   - Executes immediately, with no @claude mention required
   - Suited to scheduled tasks and PR automation

2. **If no `prompt` but @claude is mentioned** → Runs in **interactive mode**

   - Responds to the @claude mention that triggered the run
   - Creates tracking comments with progress

3. **If neither** → No action is taken
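
A scheduled run illustrates these rules: it has no comment to mention @claude in, so the `prompt` input is what makes the action do anything. The cron expression, names, permissions, and prompt text in this sketch are assumptions.

```yaml
name: Weekly Claude audit # Hypothetical name

on:
  schedule:
    - cron: "0 9 * * 1" # Mondays at 09:00 UTC (assumed schedule)

jobs:
  audit:
    runs-on: ubuntu-latest
    # Assumed permission set
    permissions:
      contents: read
      id-token: write
    steps:
      - uses: actions/checkout@v4
      - uses: anthropics/claude-code-action@v1
        with:
          anthropic_api_key: ${{ secrets.ANTHROPIC_API_KEY }}
          # `prompt` selects automation mode; without it, rule 3 applies
          prompt: |
            REPO: ${{ github.repository }}

            List TODO comments that look like unresolved bugs.
```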

## Advanced Configuration with `claude_args`

The `claude_args` input provides direct access to Claude Code CLI arguments:

```yaml
claude_args: |
  --max-turns 15
  --model claude-4-0-sonnet-20250805
  --allowedTools Edit,Read,Write,Bash
  --disallowedTools WebSearch
  --system-prompt "You are a senior engineer focused on code quality"
  --mcp-config '{"mcpServers": {"custom": {"command": "npx", "args": ["-y", "@example/server"]}}}'
```

### Common `claude_args` Options

| Option                   | Description                                                               | Example                                                |
| ------------------------ | ------------------------------------------------------------------------- | ------------------------------------------------------ |
| `--max-turns`            | Limit conversation turns                                                  | `--max-turns 10`                                       |
| `--model`                | Specify Claude model                                                      | `--model claude-4-0-sonnet-20250805`                   |
| `--allowedTools`         | Enable specific tools                                                     | `--allowedTools Edit,Read,Write`                       |
| `--disallowedTools`      | Disable specific tools                                                    | `--disallowedTools WebSearch`                          |
| `--system-prompt`        | Replace the entire default system prompt                                  | `--system-prompt "Focus on security"`                  |
| `--append-system-prompt` | Append to the default system prompt (keeps Claude Code's built-in prompt) | `--append-system-prompt "Follow our coding standards"` |
| `--mcp-config`           | Add MCP server config                                                     | `--mcp-config '{"mcpServers": {...}}'`                 |
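
The two system prompt flags are easy to confuse during migration. This sketch contrasts them as alternative steps, so pick one rather than running both. The step names and task prompt are placeholders.

```yaml
# Matches v0 `custom_instructions`: the built-in prompt is kept
- name: Append instructions # Hypothetical name
  uses: anthropics/claude-code-action@v1
  with:
    anthropic_api_key: ${{ secrets.ANTHROPIC_API_KEY }}
    prompt: "Review the repository for security issues"
    claude_args: |
      --append-system-prompt "Follow our coding standards"

# Discards the built-in prompt and uses only this text
- name: Replace instructions # Hypothetical name
  uses: anthropics/claude-code-action@v1
  with:
    anthropic_api_key: ${{ secrets.ANTHROPIC_API_KEY }}
    prompt: "Review the repository for security issues"
    claude_args: |
      --system-prompt "Focus on security"
```

Keep comments outside the `claude_args` block: inside a YAML `|` block, a line starting with `#` is part of the string, not a comment.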

## Provider-Specific Updates

### AWS Bedrock

```yaml
- uses: anthropics/claude-code-action@v1
  with:
    use_bedrock: "true"
    claude_args: |
      --model anthropic.claude-4-0-sonnet-20250805-v1:0
```
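
The step also needs AWS credentials on the runner. A minimal sketch, assuming OIDC through `aws-actions/configure-aws-credentials`. The secret name `AWS_ROLE_TO_ASSUME`, the region, and the prompt are hypothetical, and you should confirm the model ID is enabled in your account.

```yaml
jobs:
  claude-bedrock:
    runs-on: ubuntu-latest
    permissions:
      contents: read
      id-token: write # Lets the job request an OIDC token
    steps:
      - uses: actions/checkout@v4
      - uses: aws-actions/configure-aws-credentials@v4
        with:
          role-to-assume: ${{ secrets.AWS_ROLE_TO_ASSUME }} # Hypothetical secret
          aws-region: us-east-1 # Assumed region
      - uses: anthropics/claude-code-action@v1
        with:
          use_bedrock: "true"
          prompt: "Summarize this repository" # Placeholder task
          claude_args: |
            --model anthropic.claude-4-0-sonnet-20250805-v1:0
```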

### Google Vertex AI

```yaml
- uses: anthropics/claude-code-action@v1
  with:
    use_vertex: "true"
    claude_args: |
      --model claude-4-0-sonnet@20250805
```
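
Vertex AI needs Google Cloud credentials plus a project and region. This sketch assumes Workload Identity Federation through `google-github-actions/auth`. The secret and variable names, region, and prompt are hypothetical, and the two environment variable names are assumptions to verify for your setup.

```yaml
jobs:
  claude-vertex:
    runs-on: ubuntu-latest
    permissions:
      contents: read
      id-token: write # Lets the job request an OIDC token
    steps:
      - uses: actions/checkout@v4
      - uses: google-github-actions/auth@v2
        with:
          # Hypothetical secret names
          workload_identity_provider: ${{ secrets.GCP_WORKLOAD_IDENTITY_PROVIDER }}
          service_account: ${{ secrets.GCP_SERVICE_ACCOUNT }}
      - uses: anthropics/claude-code-action@v1
        env:
          # Assumed variable names and values
          ANTHROPIC_VERTEX_PROJECT_ID: ${{ vars.GCP_PROJECT_ID }}
          CLOUD_ML_REGION: us-east5
        with:
          use_vertex: "true"
          prompt: "Summarize this repository" # Placeholder task
          claude_args: |
            --model claude-4-0-sonnet@20250805
```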

## MCP Configuration Migration

### Adding Custom MCP Servers

**Before (v0.x):**

```yaml
- uses: anthropics/claude-code-action@beta
  with:
    mcp_config: |
      {
        "mcpServers": {
          "custom-server": {
            "command": "npx",
            "args": ["-y", "@example/server"]
          }
        }
      }
```

**After (v1.0):**

```yaml
- uses: anthropics/claude-code-action@v1
  with:
    claude_args: |
      --mcp-config '{"mcpServers": {"custom-server": {"command": "npx", "args": ["-y", "@example/server"]}}}'
```

You can also pass MCP configuration from a file:

```yaml
- uses: anthropics/claude-code-action@v1
  with:
    claude_args: |
      --mcp-config /path/to/mcp-config.json
```
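
The file must exist on the runner before the action starts. One option is to write it in an earlier step, which lets you reuse your v0.x `mcp_config` JSON unchanged. In this sketch, the temp-directory path is an assumption, `search` is a hypothetical tool name, and the `mcp__<server>__<tool>` naming is assumed to match your CLI version.

```yaml
steps:
  - uses: actions/checkout@v4
  - name: Write MCP config # Hypothetical name
    run: |
      # The quoted delimiter stops the shell from expanding the JSON
      cat > "$RUNNER_TEMP/mcp-config.json" <<'EOF'
      {
        "mcpServers": {
          "custom-server": {
            "command": "npx",
            "args": ["-y", "@example/server"]
          }
        }
      }
      EOF
  - uses: anthropics/claude-code-action@v1
    with:
      anthropic_api_key: ${{ secrets.ANTHROPIC_API_KEY }}
      # `search` is a hypothetical tool exposed by custom-server
      claude_args: |
        --mcp-config ${{ runner.temp }}/mcp-config.json
        --allowedTools Read,mcp__custom-server__search
```

A file also avoids nesting single and double quotes on one long `claude_args` line.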

## Step-by-Step Migration Checklist

- [ ] Update action version from `@beta` to `@v1`
- [ ] Remove the `mode` input (now auto-detected)
- [ ] Replace `direct_prompt` with `prompt`
- [ ] Replace `override_prompt` with `prompt` using GitHub context
- [ ] Move `custom_instructions` to `claude_args` with `--append-system-prompt`
- [ ] Convert `max_turns` to `claude_args` with `--max-turns`
- [ ] Convert `model` to `claude_args` with `--model`
- [ ] Convert `allowed_tools` to `claude_args` with `--allowedTools`
- [ ] Convert `disallowed_tools` to `claude_args` with `--disallowedTools`
- [ ] Move `claude_env` to `settings` JSON format
- [ ] Move `mcp_config` to `claude_args` with `--mcp-config`
- [ ] Replace `timeout_minutes` with GitHub Actions `timeout-minutes` at job level
- [ ] **Optional**: Add `track_progress: true` if you need tracking comments in automation mode
- [ ] Test the workflow in a non-production environment
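
The checklist can be sketched as one migrated workflow, with comments naming the v0.x input each setting replaces. The manual `workflow_dispatch` trigger, names, permissions, and prompt are assumptions meant for a trial run in a test repository.

```yaml
name: Claude migration test # Hypothetical name

on:
  workflow_dispatch: # Assumed trigger: run by hand while testing

jobs:
  claude:
    runs-on: ubuntu-latest
    timeout-minutes: 30 # Was `timeout_minutes`
    # Assumed permission set
    permissions:
      contents: read
      id-token: write
    steps:
      - uses: actions/checkout@v4
      - uses: anthropics/claude-code-action@v1 # Was @beta; `mode` removed
        with:
          anthropic_api_key: ${{ secrets.ANTHROPIC_API_KEY }}
          # Was `direct_prompt` or `override_prompt`
          prompt: |
            REPO: ${{ github.repository }}

            Summarize the project layout.
          # Was `claude_env`
          settings: |
            { "env": { "NODE_ENV": "test", "CI": "true" } }
          # Was, in order: `custom_instructions`, `max_turns`, `model`,
          # `allowed_tools`, `disallowed_tools`
          claude_args: |
            --append-system-prompt "Follow our coding standards"
            --max-turns 10
            --model claude-4-0-sonnet-20250805
            --allowedTools Read
            --disallowedTools WebSearch
```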

## Getting Help

If you encounter issues during migration:

1. Check the [FAQ](./faq.md) for common questions
2. Review [example workflows](../examples/) for reference
3. Open an [issue](https://github.com/anthropics/claude-code-action/issues) for support

## Version Compatibility

- **v0.x workflows** continue to work but emit deprecation warnings
- **v1.0** is the recommended version for all new workflows
- Future versions may remove deprecated inputs entirely
