# Setup Guide

## Manual Setup (Direct API)

**Requirements**: You must be a repository admin to complete these steps.

1. Install the Claude GitHub app on your repository: https://github.com/apps/claude
2. Add authentication to your repository secrets ([Learn how to use secrets in GitHub Actions](https://docs.github.com/en/actions/security-for-github-actions/security-guides/using-secrets-in-github-actions)):
   - Either `ANTHROPIC_API_KEY` for API key authentication
   - Or `CLAUDE_CODE_OAUTH_TOKEN` for OAuth token authentication (Pro and Max users can generate this by running `claude setup-token` locally)
3. Copy the workflow file from [`examples/claude.yml`](../examples/claude.yml) into your repository's `.github/workflows/` directory
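
To show how these steps fit together, here is a minimal sketch of a workflow that reads the secret from step 2. It is not a copy of `examples/claude.yml`, so prefer the example file where the two differ.

```yaml
name: Claude # any workflow name works
on:
  issue_comment:
    types: [created]

jobs:
  claude-response:
    # Only run when the comment mentions @claude
    if: contains(github.event.comment.body, '@claude')
    runs-on: ubuntu-latest
    permissions:
      contents: write
      pull-requests: write
      issues: write
      id-token: write # required by the default GitHub App authentication path
    steps:
      # Check out the repository so Claude can read the code
      - uses: actions/checkout@v6

      - uses: anthropics/claude-code-action@v1
        with:
          anthropic_api_key: ${{ secrets.ANTHROPIC_API_KEY }}
          # For OAuth, replace the line above with:
          # claude_code_oauth_token: ${{ secrets.CLAUDE_CODE_OAUTH_TOKEN }}
```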

> Don't want to store a static API key at all? See [Workload Identity Federation](#workload-identity-federation) below.

## Workload Identity Federation

Workload Identity Federation (WIF) lets the action authenticate to the Claude API by exchanging the workflow's GitHub Actions OIDC token for a short-lived Anthropic access token, so there is no `ANTHROPIC_API_KEY` secret to create, store, or rotate.

### One-time setup in the Claude Console

You need admin access to your Anthropic organization (Console → **Settings → Workload identity**):

1. **Register an issuer** for GitHub Actions with issuer URL `https://token.actions.githubusercontent.com` (JWKS source: `discovery`).
2. **Create a service account** (Settings → Service accounts) and add it to the workspace it should act in. Note the `svac_...` ID.
3. **Create a federation rule** targeting that service account, matched to your repository's OIDC claims (for example a subject prefix of `repo:your-org/your-repo:`). Note the `fdrl_...` rule ID.

See the [Workload Identity Federation documentation](https://platform.claude.com/docs/en/manage-claude/workload-identity-federation) for full details.
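
If you are unsure which claims your federation rule should match, a throwaway workflow can print them. This is a minimal sketch, assuming `actions/github-script` and a manual trigger; neither is part of this action. It logs only the `iss`, `aud`, and `sub` claims, never the token itself.

```yaml
name: Inspect OIDC claims # hypothetical debugging workflow
on: workflow_dispatch

jobs:
  inspect:
    runs-on: ubuntu-latest
    permissions:
      id-token: write # required to request the OIDC token
    steps:
      - uses: actions/github-script@v7 # assumption: used only as a debugging helper
        with:
          script: |
            // Request a token with the audience the action uses by default
            const token = await core.getIDToken('https://api.anthropic.com');
            // A JWT is header.payload.signature; decode the payload without verifying it
            const payload = Buffer.from(token.split('.')[1], 'base64url').toString('utf8');
            const { iss, aud, sub } = JSON.parse(payload);
            core.info(JSON.stringify({ iss, aud, sub }, null, 2));
```

With GitHub's default subject format, the part of `sub` after `repo:your-org/your-repo:` depends on how the job ran (branch, pull request, or environment). A prefix match therefore covers more cases than an exact match.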

### Workflow configuration

```yaml
jobs:
  claude-response:
    runs-on: ubuntu-latest
    permissions:
      contents: write
      pull-requests: write
      issues: write
      id-token: write # required: used to fetch the GitHub OIDC token
    steps:
      - uses: anthropics/claude-code-action@v1
        with:
          anthropic_federation_rule_id: fdrl_xxxxxxxxxxxx
          anthropic_organization_id: 00000000-0000-0000-0000-000000000000
          anthropic_service_account_id: svac_xxxxxxxxxxxx
          # Optional when the federation rule targets a single workspace:
          anthropic_workspace_id: wrkspc_xxxxxxxxxxxx
```

These values are identifiers, not credentials, so they can live directly in the workflow file (or in repository variables).
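
For example, a sketch of the same step reading the identifiers from repository variables. The variable names are hypothetical; use whatever names you define under Settings → Secrets and variables → Actions → Variables.

```yaml
- uses: anthropics/claude-code-action@v1
  with:
    # Hypothetical variable names; the values are the IDs from the Claude Console
    anthropic_federation_rule_id: ${{ vars.ANTHROPIC_FEDERATION_RULE_ID }}
    anthropic_organization_id: ${{ vars.ANTHROPIC_ORGANIZATION_ID }}
    anthropic_service_account_id: ${{ vars.ANTHROPIC_SERVICE_ACCOUNT_ID }}
    anthropic_workspace_id: ${{ vars.ANTHROPIC_WORKSPACE_ID }}
```

Variables let you change an ID without editing every workflow file that uses it.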

Notes:

- The workflow must grant `id-token: write` permission so the action can fetch a GitHub OIDC token. The default GitHub App authentication path already requires this permission.
- Do not set `anthropic_api_key` or `claude_code_oauth_token` alongside the federation inputs. A static credential takes precedence, so federation will not be used.
- The GitHub OIDC token is requested with audience `https://api.anthropic.com` by default, so set the federation rule's expected audience to that value (or leave the rule's audience unmatched). Use `anthropic_oidc_audience` only if your rule expects a different audience.
- Inline comment classification (`classify_inline_comments`) currently requires `anthropic_api_key`; with federation it is skipped and unconfirmed inline comments are posted directly.
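
As a minimal sketch of the audience override, assume your federation rule expects a custom audience. The audience value is hypothetical and should equal whatever the rule is configured to expect.

```yaml
- uses: anthropics/claude-code-action@v1
  with:
    anthropic_federation_rule_id: fdrl_xxxxxxxxxxxx
    anthropic_organization_id: 00000000-0000-0000-0000-000000000000
    anthropic_service_account_id: svac_xxxxxxxxxxxx
    # Hypothetical audience; replaces the default https://api.anthropic.com
    anthropic_oidc_audience: https://claude-ci.example.com
    # No anthropic_api_key or claude_code_oauth_token: either one would override federation
```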

## Using a Custom GitHub App

If you prefer not to install the official Claude app, you can create your own GitHub App to use with this action. This gives you complete control over permissions and access.

**When you may want to use a custom GitHub App:**

- You need more restrictive permissions than the official app
- Organization policies prevent installing third-party apps
- You're using AWS Bedrock or Google Vertex AI

### Option 1: Quick Setup with App Manifest (Recommended)

The fastest way to create a custom GitHub App is to use our pre-configured manifest, which sets all required permissions for you.

**Steps:**

1. **Create the app:**

   **🚀 [Download the Quick Setup Tool](./create-app.html)** (Right-click → "Save Link As" or "Download Linked File")

   After downloading, open `create-app.html` in your web browser:

   - **For Personal Accounts:** Click the "Create App for Personal Account" button
   - **For Organizations:** Enter your organization name and click "Create App for Organization"

   The tool configures all required permissions and submits the manifest to GitHub.

   Alternatively, you can use the manifest file directly:

   - Use the [`github-app-manifest.json`](../github-app-manifest.json) file from this repository
   - Visit https://github.com/settings/apps/new (for personal) or your organization's app settings
   - Look for the "Create from manifest" option and paste the JSON content

2. **Complete the creation flow:**

   - GitHub will show you a preview of the app configuration
   - Confirm the app name (you can customize it)
   - Click "Create GitHub App"
   - The app will be created with all required permissions automatically configured

3. **Generate and download a private key:**

   - After creating the app, you'll be redirected to the app settings
   - Scroll down to "Private keys"
   - Click "Generate a private key"
   - Download the `.pem` file (keep this secure!)

4. **Continue with installation:** Skip to step 3 of [Option 2: Manual Setup](#option-2-manual-setup) to install the app and configure your workflow.

### Option 2: Manual Setup

If you prefer to configure the app manually or need custom permissions:

1. **Create a new GitHub App:**

   - Go to https://github.com/settings/apps (for personal apps) or your organization's settings
   - Click "New GitHub App"
   - Configure the app with these minimum permissions:
     - **Repository permissions:**
       - Contents: Read & Write
       - Issues: Read & Write
       - Pull requests: Read & Write
     - **Account permissions:** None required
   - Set "Where can this GitHub App be installed?" to your preference
   - Create the app

2. **Generate and download a private key:**

   - After creating the app, scroll down to "Private keys"
   - Click "Generate a private key"
   - Download the `.pem` file (keep this secure!)

3. **Install the app on your repository:**

   - Go to the app's settings page
   - Click "Install App"
   - Select the repositories where you want to use Claude

4. **Add the app credentials to your repository secrets:**

   - Go to your repository's Settings → Secrets and variables → Actions
   - Add these secrets:
     - `APP_ID`: Your GitHub App's ID (found in the app settings)
     - `APP_PRIVATE_KEY`: The contents of the downloaded `.pem` file

5. **Update your workflow to use the custom app:**

   ```yaml
   name: Claude with Custom App
   on:
     issue_comment:
       types: [created]
     # ... other triggers

   jobs:
     claude-response:
       runs-on: ubuntu-latest
       steps:
         # Generate a token from your custom app
         - name: Generate GitHub App token
           id: app-token
           uses: actions/create-github-app-token@v1
           with:
             app-id: ${{ secrets.APP_ID }}
             private-key: ${{ secrets.APP_PRIVATE_KEY }}

         # Use Claude with your custom app's token
         - uses: anthropics/claude-code-action@v1
           with:
             anthropic_api_key: ${{ secrets.ANTHROPIC_API_KEY }}
             github_token: ${{ steps.app-token.outputs.token }}
             # ... other configuration
   ```

**Important notes:**

- The custom app must have read/write permissions for Issues, Pull Requests, and Contents
- Your app's token will have the exact permissions you configured, nothing more

For more information on creating GitHub Apps, see the [GitHub documentation](https://docs.github.com/en/apps/creating-github-apps).

## Security Best Practices

**⚠️ IMPORTANT: Never commit API keys directly to your repository! Always use GitHub Actions secrets.**

To securely use your Anthropic API key:

1. Add your API key as a repository secret:

   - Go to your repository's Settings
   - Navigate to "Secrets and variables" → "Actions"
   - Click "New repository secret"
   - Name it `ANTHROPIC_API_KEY`
   - Paste your API key as the value and click "Add secret"

2. Reference the secret in your workflow:
   ```yaml
   anthropic_api_key: ${{ secrets.ANTHROPIC_API_KEY }}
   ```

**Never do this:**

```yaml
# ❌ WRONG - Exposes your API key
anthropic_api_key: "sk-ant-..."
```

**Always do this:**

```yaml
# ✅ CORRECT - Uses GitHub secrets
anthropic_api_key: ${{ secrets.ANTHROPIC_API_KEY }}
```

This applies to all sensitive values, including API keys, access tokens, and other credentials.
We also recommend using short-lived tokens whenever possible.
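
The same rules apply to your own `run` steps. This sketch uses the job's built-in `GITHUB_TOKEN`, which expires when the job ends, and passes a long-lived secret through `env` instead of writing it into the script. The `SERVICE_TOKEN` secret and the service URL are hypothetical.

```yaml
jobs:
  example:
    runs-on: ubuntu-latest
    permissions:
      issues: read # limits what the built-in token can do
    steps:
      - name: List issues with the short-lived job token
        env:
          GH_TOKEN: ${{ github.token }} # read by the gh CLI
        run: |
          gh issue list --repo "$GITHUB_REPOSITORY"

      - name: Call an external service
        env:
          SERVICE_TOKEN: ${{ secrets.SERVICE_TOKEN }} # hypothetical secret
        run: |
          # Hypothetical endpoint; the token comes from the environment
          curl --fail -H "Authorization: Bearer $SERVICE_TOKEN" https://service.example.com/status
```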

## Setting Up GitHub Secrets

1. Go to your repository's Settings
2. Click "Secrets and variables" → "Actions"
3. Click "New repository secret"
4. Enter the name and value for one authentication method:
   - API key: name it `ANTHROPIC_API_KEY` and paste your Anthropic API key (starting with `sk-ant-`) as the value
   - OAuth token: name it `CLAUDE_CODE_OAUTH_TOKEN` and paste your Claude Code OAuth token as the value (Pro and Max users can generate one by running `claude setup-token` locally)
5. Click "Add secret"
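
To confirm that a workflow can see the secret, you could add a check step before the Claude step. This is a hypothetical helper, not part of the action. It relies on an unset secret evaluating to an empty string, and it never prints the values.

```yaml
- name: Check that a Claude credential is configured # hypothetical helper step
  env:
    API_KEY: ${{ secrets.ANTHROPIC_API_KEY }}
    OAUTH_TOKEN: ${{ secrets.CLAUDE_CODE_OAUTH_TOKEN }}
  run: |
    # Fail early if neither secret is available to this job
    if [ -z "$API_KEY" ] && [ -z "$OAUTH_TOKEN" ]; then
      echo "::error::Set ANTHROPIC_API_KEY or CLAUDE_CODE_OAUTH_TOKEN"
      exit 1
    fi
```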

### Best Practices for Authentication

1. ✅ Always use `${{ secrets.ANTHROPIC_API_KEY }}` or `${{ secrets.CLAUDE_CODE_OAUTH_TOKEN }}` in workflows
2. ✅ Keep API keys and tokens out of version control
3. ✅ Regularly rotate your API keys and tokens
4. ✅ Use environment secrets for organization-wide access
5. ❌ Never share API keys or tokens in pull requests or issues
6. ❌ Avoid logging workflow variables that might contain keys
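
GitHub masks stored secrets in logs, but a value produced at runtime is generally not masked until you register it. This minimal sketch reads the API key from an environment secret and masks a runtime value. The `claude` environment, the `SESSION_TOKEN` name, and the random stand-in value are assumptions.

```yaml
jobs:
  claude-response:
    runs-on: ubuntu-latest
    environment: claude # hypothetical environment that stores ANTHROPIC_API_KEY
    permissions:
      contents: write
      pull-requests: write
      issues: write
      id-token: write
    steps:
      - name: Mask a value created at runtime
        run: |
          # Stand-in for a real token fetched during the job
          token="$(openssl rand -hex 16)"
          # Register the value so later log output shows *** instead
          echo "::add-mask::$token"
          # Hypothetical variable name, exported to later steps
          echo "SESSION_TOKEN=$token" >> "$GITHUB_ENV"

      - uses: anthropics/claude-code-action@v1
        with:
          anthropic_api_key: ${{ secrets.ANTHROPIC_API_KEY }}
```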
