# Solutions & Use Cases

This guide provides complete, ready-to-use solutions for common automation scenarios with Claude Code Action. Each solution includes working examples, configuration details, and expected outcomes.

## 📋 Table of Contents

- [Automatic PR Code Review](#automatic-pr-code-review)
- [Review Only Specific File Paths](#review-only-specific-file-paths)
- [Review PRs from External Contributors](#review-prs-from-external-contributors)
- [Custom PR Review Checklist](#custom-pr-review-checklist)
- [Scheduled Repository Maintenance](#scheduled-repository-maintenance)
- [Issue Auto-Triage and Labeling](#issue-auto-triage-and-labeling)
- [Documentation Sync on API Changes](#documentation-sync-on-api-changes)
- [Security-Focused PR Reviews](#security-focused-pr-reviews)
- [Tips for All Solutions](#tips-for-all-solutions)

---

## Automatic PR Code Review

> The action skips pull requests from forks unless [`allow_fork_prs`](./security.md#pull-requests-from-forks) is `true`.

**When to use:** Automatically review every PR opened or updated in your repository.

### Basic Example (No Tracking)

```yaml
name: Claude Auto Review
on:
  pull_request:
    types: [opened, synchronize]

jobs:
  review:
    runs-on: ubuntu-latest
    permissions:
      contents: read
      pull-requests: write
      id-token: write
    steps:
      - uses: actions/checkout@v6
        with:
          fetch-depth: 1

      - uses: anthropics/claude-code-action@v1
        with:
          anthropic_api_key: ${{ secrets.ANTHROPIC_API_KEY }}
          prompt: |
            REPO: ${{ github.repository }}
            PR NUMBER: ${{ github.event.pull_request.number }}

            Please review this pull request with a focus on:
            - Code quality and best practices
            - Potential bugs or issues
            - Security implications
            - Performance considerations

            Note: The PR branch is already checked out in the current working directory.

            Use `gh pr comment` for top-level feedback.
            Use `mcp__github_inline_comment__create_inline_comment` (with `confirmed: true`) to highlight specific code issues.
            Only post GitHub comments - don't submit review text as messages.

          claude_args: |
            --allowedTools "mcp__github_inline_comment__create_inline_comment,Bash(gh pr comment:*),Bash(gh pr diff:*),Bash(gh pr view:*)"
```

**Key Configuration:**

- Triggers on `opened` and `synchronize` (new commits)
- Always include `REPO` and `PR NUMBER` for context
- Specify tools for commenting and reviewing
- PR branch is pre-checked out
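
Because `synchronize` fires on every push, several quick pushes can start overlapping reviews of the same PR. One way to avoid that is a GitHub Actions `concurrency` block at the top level of the workflow. This is a minimal sketch, and the group name is an arbitrary choice:

```yaml
# Top level of the workflow, next to `on:` and `jobs:`
concurrency:
  # Assumption: the "claude-review-" prefix is hypothetical; any name unique per PR works
  group: claude-review-${{ github.event.pull_request.number }}
  # Cancel the running review when a newer commit arrives
  cancel-in-progress: true
```

A cancelled run does not post buffered inline comments, so this fits best with prompts that pass `confirmed: true`.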

**Expected Output:** Claude posts review comments directly to the PR with inline annotations where appropriate.

### Enhanced Example (With Progress Tracking)

Want visual progress tracking for PR reviews? Use `track_progress: true` to get tracking comments like in v0.x:

```yaml
name: Claude Auto Review with Tracking
on:
  pull_request:
    types: [opened, synchronize, ready_for_review, reopened]

jobs:
  review:
    runs-on: ubuntu-latest
    permissions:
      contents: read
      pull-requests: write
      id-token: write
    steps:
      - uses: actions/checkout@v6
        with:
          fetch-depth: 1

      - uses: anthropics/claude-code-action@v1
        with:
          anthropic_api_key: ${{ secrets.ANTHROPIC_API_KEY }}
          track_progress: true # ✨ Enables tracking comments
          prompt: |
            REPO: ${{ github.repository }}
            PR NUMBER: ${{ github.event.pull_request.number }}

            Please review this pull request with a focus on:
            - Code quality and best practices
            - Potential bugs or issues
            - Security implications
            - Performance considerations

            Provide detailed feedback using inline comments for specific issues.

          claude_args: |
            --allowedTools "mcp__github_inline_comment__create_inline_comment,Bash(gh pr comment:*),Bash(gh pr diff:*),Bash(gh pr view:*)"
```

**Benefits of Progress Tracking:**

- **Visual Progress Indicators**: Shows "In progress" status with checkboxes
- **Preserves Full Context**: Automatically includes all PR details, comments, and attachments
- **Migration-Friendly**: Restores the tracking comments that teams moving from v0.x are used to
- **Works with Custom Prompts**: Your prompt becomes custom instructions while maintaining GitHub context

**Expected Output:**

1. Claude creates a tracking comment: "Claude Code is reviewing this pull request..."
2. It updates the comment with progress checkboxes as it works
3. It posts detailed review feedback with inline annotations
4. It marks the tracking comment "Completed" when done

---

## Review Only Specific File Paths

**When to use:** Review PRs only when specific critical files change.

**Complete Example:**

```yaml
name: Review Critical Files
on:
  pull_request:
    types: [opened, synchronize]
    paths:
      - "src/auth/**"
      - "src/api/**"
      - "config/security.yml"

jobs:
  security-review:
    runs-on: ubuntu-latest
    permissions:
      contents: read
      pull-requests: write
      id-token: write
    steps:
      - uses: actions/checkout@v6
        with:
          fetch-depth: 1

      - uses: anthropics/claude-code-action@v1
        with:
          anthropic_api_key: ${{ secrets.ANTHROPIC_API_KEY }}
          prompt: |
            REPO: ${{ github.repository }}
            PR NUMBER: ${{ github.event.pull_request.number }}

            This PR modifies critical authentication or API files.

            Please provide a security-focused review with emphasis on:
            - Authentication and authorization flows
            - Input validation and sanitization
            - SQL injection or XSS vulnerabilities
            - API security best practices

            Note: The PR branch is already checked out.

            Post detailed security findings as PR comments.

          claude_args: |
            --allowedTools "mcp__github_inline_comment__create_inline_comment,Bash(gh pr comment:*)"
```

**Key Configuration:**

- The `paths:` filter runs the workflow only when the PR changes a matching file
- The prompt focuses the review on security for these sensitive areas
- Useful for compliance or security reviews
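
To keep the review from running on PRs that only touch tests or docs inside those directories, the filter can also take negative patterns. A minimal sketch, assuming test files end in `.test.ts` (the excluded patterns are hypothetical):

```yaml
on:
  pull_request:
    types: [opened, synchronize]
    paths:
      - "src/auth/**"
      - "src/api/**"
      - "config/security.yml"
      # Assumption: hypothetical exclusions; adjust them to your layout
      - "!**/*.test.ts"
      - "!**/*.md"
```

Order matters: a `!` pattern excludes paths matched by the patterns listed before it. The workflow still runs if the PR changes at least one file that remains included.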

**Expected Output:** Security-focused review when critical files are modified.

---

## Review PRs from External Contributors

**When to use:** Apply stricter review criteria for external or new contributors.

> As written, this doesn't run Claude on pull requests from forks, which is where first-time contributors' pull requests come from. See [Security](./security.md#pull-requests-from-forks) before you allow them.
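
If you decide to allow forks, the opt-in would look roughly like this, assuming `allow_fork_prs` is set under the step's `with:` like the action's other inputs:

```yaml
- uses: anthropics/claude-code-action@v1
  with:
    anthropic_api_key: ${{ secrets.ANTHROPIC_API_KEY }}
    # Assumption: set as a step input; lets the action run on PRs from forks
    allow_fork_prs: true
```

The flag alone may not be enough: by default, GitHub does not pass repository secrets to `pull_request` workflows triggered from forks.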

**Complete Example:**

```yaml
name: External Contributor Review
on:
  pull_request:
    types: [opened, synchronize]

jobs:
  external-review:
    if: github.event.pull_request.author_association == 'FIRST_TIME_CONTRIBUTOR'
    runs-on: ubuntu-latest
    permissions:
      contents: read
      pull-requests: write
      id-token: write
    steps:
      - uses: actions/checkout@v6
        with:
          fetch-depth: 1

      - uses: anthropics/claude-code-action@v1
        with:
          anthropic_api_key: ${{ secrets.ANTHROPIC_API_KEY }}
          prompt: |
            REPO: ${{ github.repository }}
            PR NUMBER: ${{ github.event.pull_request.number }}
            CONTRIBUTOR: ${{ github.event.pull_request.user.login }}

            This is a first-time contribution from @${{ github.event.pull_request.user.login }}.

            Please provide a comprehensive review focusing on:
            - Compliance with project coding standards
            - Proper test coverage (unit and integration)
            - Documentation for new features
            - Potential breaking changes
            - License header requirements

            Be welcoming but thorough in your review. Use inline comments for code-specific feedback.

          claude_args: |
            --allowedTools "mcp__github_inline_comment__create_inline_comment,Bash(gh pr comment:*),Bash(gh pr view:*)"
```

**Key Configuration:**

- The `if:` condition runs the job only when the author's association is `FIRST_TIME_CONTRIBUTOR`
- The prompt includes the contributor's username for context
- The review emphasizes onboarding and project standards
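
To cover external contributors more broadly, the condition can match several `author_association` values. A minimal sketch; which values count as "external" is an assumption you should adapt:

```yaml
jobs:
  external-review:
    # Assumption: these four associations are treated as external
    if: contains(fromJSON('["FIRST_TIMER", "FIRST_TIME_CONTRIBUTOR", "CONTRIBUTOR", "NONE"]'), github.event.pull_request.author_association)
    runs-on: ubuntu-latest
    # permissions and steps stay the same as in the workflow above
```

If you widen the condition, also change the "first-time contribution" line in the prompt, since it no longer holds for every PR.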

**Expected Output:** Detailed review helping new contributors understand project standards.

---

## Custom PR Review Checklist

**When to use:** Enforce specific review criteria for your team's workflow.

**Complete Example:**

```yaml
name: PR Review Checklist
on:
  pull_request:
    types: [opened, synchronize]

jobs:
  checklist-review:
    runs-on: ubuntu-latest
    permissions:
      contents: read
      pull-requests: write
      id-token: write
    steps:
      - uses: actions/checkout@v6
        with:
          fetch-depth: 1

      - uses: anthropics/claude-code-action@v1
        with:
          anthropic_api_key: ${{ secrets.ANTHROPIC_API_KEY }}
          prompt: |
            REPO: ${{ github.repository }}
            PR NUMBER: ${{ github.event.pull_request.number }}

            Review this PR against our team checklist:

            ## Code Quality
            - [ ] Code follows our style guide
            - [ ] No commented-out code
            - [ ] Meaningful variable names
            - [ ] DRY principle followed

            ## Testing
            - [ ] Unit tests for new functions
            - [ ] Integration tests for new endpoints
            - [ ] Edge cases covered
            - [ ] Test coverage > 80%

            ## Documentation
            - [ ] README updated if needed
            - [ ] API docs updated
            - [ ] Inline comments for complex logic
            - [ ] CHANGELOG.md updated

            ## Security
            - [ ] No hardcoded credentials
            - [ ] Input validation implemented
            - [ ] Proper error handling
            - [ ] No sensitive data in logs

            For each item, check if it's satisfied and comment on any that need attention.
            Post a summary comment with checklist results.

          claude_args: |
            --allowedTools "mcp__github_inline_comment__create_inline_comment,Bash(gh pr comment:*)"
```

**Key Configuration:**

- The checklist lives in the prompt, grouped by category
- Claude checks each item in turn and comments on the ones that need attention
- Replace the items with your team's own criteria
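
An item like "Test coverage > 80%" can't be judged from the diff alone. One option is to produce a report in an earlier step and point Claude at it. A minimal sketch, assuming an npm project whose `npm test` runs Jest; the file name `coverage-report.txt` is hypothetical:

```yaml
steps:
  - uses: actions/checkout@v6
    with:
      fetch-depth: 1

  - run: npm ci

  # Assumption: `npm test` runs Jest, so --coverage prints a coverage table
  - run: npm test -- --coverage > coverage-report.txt 2>&1
    continue-on-error: true # Still run the review if tests fail

  - uses: anthropics/claude-code-action@v1
    with:
      anthropic_api_key: ${{ secrets.ANTHROPIC_API_KEY }}
      prompt: |
        REPO: ${{ github.repository }}
        PR NUMBER: ${{ github.event.pull_request.number }}

        [Your checklist]

        Use coverage-report.txt to check the test coverage item.

      claude_args: |
        --allowedTools "Read,mcp__github_inline_comment__create_inline_comment,Bash(gh pr comment:*),Bash(gh pr diff:*)"
```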

**Expected Output:** Systematic review with checklist results and specific feedback.

---

## Scheduled Repository Maintenance

**When to use:** Run routine maintenance checks on a schedule.

**Complete Example:**

```yaml
name: Weekly Maintenance
on:
  schedule:
    - cron: "0 0 * * 0" # Every Sunday at midnight UTC
  workflow_dispatch: # Manual trigger option

jobs:
  maintenance:
    runs-on: ubuntu-latest
    permissions:
      contents: write
      issues: write
      pull-requests: write
      id-token: write
    steps:
      - uses: actions/checkout@v6
        with:
          fetch-depth: 0

      - uses: anthropics/claude-code-action@v1
        with:
          anthropic_api_key: ${{ secrets.ANTHROPIC_API_KEY }}
          prompt: |
            REPO: ${{ github.repository }}

            Perform weekly repository maintenance:

            1. Check for outdated dependencies in package.json
            2. Scan for security vulnerabilities using `npm audit`
            3. Review open issues older than 90 days
            4. Check for TODO comments in recent commits
            5. Verify README.md examples still work

            Create a single issue summarizing any findings.
            If critical security issues are found, also comment on open PRs.

          claude_args: |
            --allowedTools "Read,Bash(npm:*),Bash(gh issue:*),Bash(git:*)"
```

**Key Configuration:**

- `schedule:` runs the workflow weekly
- `workflow_dispatch:` lets you start it manually
- Broad tool permissions (`npm`, `gh issue`, `git`) cover the analysis steps
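
Manual runs can also take parameters. This sketch makes the 90-day threshold adjustable; the input name `stale_days` is hypothetical. Scheduled runs have no inputs, so the expression falls back to `90`:

```yaml
on:
  schedule:
    - cron: "0 0 * * 0"
  workflow_dispatch:
    inputs:
      stale_days: # Assumption: hypothetical input name
        description: "Age in days after which an open issue is reviewed"
        default: "90"

jobs:
  maintenance:
    runs-on: ubuntu-latest
    # permissions and checkout stay the same as in the workflow above
    steps:
      - uses: anthropics/claude-code-action@v1
        with:
          anthropic_api_key: ${{ secrets.ANTHROPIC_API_KEY }}
          prompt: |
            REPO: ${{ github.repository }}

            Review open issues older than ${{ github.event.inputs.stale_days || '90' }} days.

          claude_args: |
            --allowedTools "Bash(gh issue:*)"
```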

**Expected Output:** A weekly maintenance report posted as a GitHub issue.

---

## Issue Auto-Triage and Labeling

**When to use:** Automatically categorize and prioritize new issues.

**Complete Example:**

```yaml
name: Issue Triage
on:
  issues:
    types: [opened]

jobs:
  triage:
    runs-on: ubuntu-latest
    permissions:
      issues: write
      id-token: write
    steps:
      - uses: actions/checkout@v4
      - uses: anthropics/claude-code-action@v1
        with:
          anthropic_api_key: ${{ secrets.ANTHROPIC_API_KEY }}
          prompt: |
            REPO: ${{ github.repository }}
            ISSUE NUMBER: ${{ github.event.issue.number }}

            Read this new issue with `./scripts/gh.sh issue view`, then:
            1. Determine if it's a bug report, feature request, or question
            2. Assess priority (critical, high, medium, low)
            3. Suggest appropriate labels
            4. Check if it duplicates existing issues

            Use ./scripts/gh.sh to interact with GitHub:
            - `./scripts/gh.sh issue view [number]` to view the issue
            - `./scripts/gh.sh search issues "query"` to find similar issues
            - `./scripts/gh.sh label list` to see available labels

            Based on your analysis, add the appropriate labels using:
            `./scripts/edit-issue-labels.sh --add-label "label1" --add-label "label2"`
            (the issue number is read automatically from the workflow event)

            If it appears to be a duplicate, post a comment mentioning the original issue.

          claude_args: |
            --allowedTools "Bash(./scripts/gh.sh:*),Bash(./scripts/edit-issue-labels.sh:*)"
```

**Key Configuration:**

- Triggered on new issues
- Claude reads the issue itself. The prompt only has its number, because anyone who can open an issue controls its title and body
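- Labels are applied through `edit-issue-labels.sh`. The duplicate comment only works if one of the allowed scripts can post comments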
- Requires `scripts/gh.sh` and `scripts/edit-issue-labels.sh` in your repo (see this repo's `scripts/` directory for examples)
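
To illustrate why the prompt carries only the issue number, compare the two fragments below. They are sketches of the `prompt` input only, and the instruction text is illustrative:

```yaml
# Avoid: text written by the issue author is pasted straight into the prompt
prompt: |
  Triage this issue: ${{ github.event.issue.title }}
  ${{ github.event.issue.body }}
---
# Prefer: pass the number and let Claude fetch the issue through an allowed tool
# Assumption: scripts/gh.sh exists in your repo, as in the workflow above
prompt: |
  ISSUE NUMBER: ${{ github.event.issue.number }}
  Read this issue with `./scripts/gh.sh issue view`, then triage it.
```

Claude still reads untrusted text in the second form, so keep `--allowedTools` narrow as well.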

**Expected Output:** Automatically labeled and categorized issues.

---

## Documentation Sync on API Changes

**When to use:** Keep docs up to date when API code changes.

**Complete Example:**

```yaml
name: Sync API Documentation
on:
  pull_request:
    types: [opened, synchronize]
    paths:
      - "src/api/**/*.ts"
      - "src/routes/**/*.ts"

jobs:
  doc-sync:
    runs-on: ubuntu-latest
    permissions:
      contents: write
      pull-requests: write
      id-token: write
    steps:
      - uses: actions/checkout@v6
        with:
          ref: ${{ github.event.pull_request.head.ref }}
          fetch-depth: 0

      - uses: anthropics/claude-code-action@v1
        with:
          anthropic_api_key: ${{ secrets.ANTHROPIC_API_KEY }}
          prompt: |
            REPO: ${{ github.repository }}
            PR NUMBER: ${{ github.event.pull_request.number }}

            This PR modifies API endpoints. Please:

            1. Review the API changes in src/api and src/routes
            2. Update API.md to document any new or changed endpoints
            3. Ensure OpenAPI spec is updated if needed
            4. Update example requests/responses

            Use standard REST API documentation format.
            Commit any documentation updates to this PR branch.

          claude_args: |
            --allowedTools "Read,Write,Edit,Bash(git:*)"
```

**Key Configuration:**

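- The `paths:` filter limits runs to PRs that change TypeScript files in `src/api` or `src/routes`
- `contents: write` lets the workflow push doc updates to the PR branch
- `Bash(git:*)` lets Claude commit its changes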
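
Depending on the token used for the push, Claude's documentation commit can fire another `synchronize` event, and the `paths:` filter still matches because it is evaluated against the PR's full diff. A minimal guard, assuming the commit is pushed by an account whose name ends in `[bot]`:

```yaml
jobs:
  doc-sync:
    # Assumption: the doc commit is pushed by a "[bot]" account.
    # The ${{ }} wrapper is required because a bare ! has special meaning in YAML.
    if: ${{ !endsWith(github.actor, '[bot]') }}
    runs-on: ubuntu-latest
    # permissions and steps stay the same as in the workflow above
```

This also skips runs started by other bots, such as Dependabot.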

**Expected Output:** API documentation automatically updated with code changes.

---

## Security-Focused PR Reviews

**When to use:** Run a deep security analysis on PRs in sensitive repositories.

**Complete Example:**

```yaml
name: Security Review
on:
  pull_request:
    types: [opened, synchronize]

jobs:
  security:
    runs-on: ubuntu-latest
    permissions:
      contents: read
      pull-requests: write
      security-events: write
      id-token: write
    steps:
      - uses: actions/checkout@v6
        with:
          fetch-depth: 1

      - uses: anthropics/claude-code-action@v1
        with:
          anthropic_api_key: ${{ secrets.ANTHROPIC_API_KEY }}
          # Optional: Add track_progress: true for visual progress tracking during security reviews
          # track_progress: true
          prompt: |
            REPO: ${{ github.repository }}
            PR NUMBER: ${{ github.event.pull_request.number }}

            Perform a comprehensive security review:

            ## OWASP Top 10 Analysis
            - SQL Injection vulnerabilities
            - Cross-Site Scripting (XSS)
            - Broken Authentication
            - Sensitive Data Exposure
            - XML External Entities (XXE)
            - Broken Access Control
            - Security Misconfiguration
            - Cross-Site Request Forgery (CSRF)
            - Using Components with Known Vulnerabilities
            - Insufficient Logging & Monitoring

            ## Additional Security Checks
            - Hardcoded secrets or credentials
            - Insecure cryptographic practices
            - Unsafe deserialization
            - Server-Side Request Forgery (SSRF)
            - Race conditions or TOCTOU issues

            Rate severity as: CRITICAL, HIGH, MEDIUM, LOW, or NONE.
            Post detailed findings with recommendations.

          claude_args: |
            --allowedTools "mcp__github_inline_comment__create_inline_comment,Bash(gh pr comment:*),Bash(gh pr diff:*)"
```

**Key Configuration:**

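- The prompt lists the vulnerability classes to check, grouped by section
- The first section mostly follows the 2017 OWASP Top 10, with CSRF carried over from the 2013 edition
- Each finding is rated from CRITICAL to NONE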
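
The severity ratings are easier to scan if every finding uses the same layout. A sketch of how the end of the prompt could spell that out; the template fields and the inline/summary split are assumptions, not a format the action requires:

```yaml
# Assumption: the finding template below is illustrative
prompt: |
  REPO: ${{ github.repository }}
  PR NUMBER: ${{ github.event.pull_request.number }}

  [Security checks from the workflow above]

  Report each finding as:
  **SEVERITY: short title**
  - Location: file and line
  - Risk: how the issue could be exploited
  - Recommendation: the change that fixes it

  Post CRITICAL and HIGH findings as inline comments.
  List all findings, highest severity first, in one `gh pr comment` summary.
```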

**Expected Output:** Detailed security analysis with prioritized findings.

---

## Tips for All Solutions

### Always Include GitHub Context

```yaml
prompt: |
  REPO: ${{ github.repository }}
  PR NUMBER: ${{ github.event.pull_request.number }}
  [Your specific instructions]
```

### Common Tool Permissions

- **PR Comments**: `Bash(gh pr comment:*)`
- **Inline Comments**: `mcp__github_inline_comment__create_inline_comment`. Pass `confirmed: true` to post a comment immediately. Without it, the comment is buffered and classified after the session ends: real review comments are posted and test/probe comments are filtered out, which keeps subagent test comments from reaching PRs. If the run is cancelled, times out, or crashes first, buffered comments are not posted. With a custom `ANTHROPIC_BASE_URL`, buffered comments are posted without being classified. To disable classification entirely, set `classify_inline_comments: 'false'` on the action.
- **File Operations**: `Read,Write,Edit`
- **Git Operations**: `Bash(git:*)`
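
These permissions are combined into one comma-separated `--allowedTools` value. A minimal sketch of a comment-only review step that also turns classification off; the particular tool selection is an assumption:

```yaml
- uses: anthropics/claude-code-action@v1
  with:
    anthropic_api_key: ${{ secrets.ANTHROPIC_API_KEY }}
    classify_inline_comments: "false" # Disable inline comment classification
    prompt: |
      REPO: ${{ github.repository }}
      PR NUMBER: ${{ github.event.pull_request.number }}
      [Your specific instructions]
    # Assumption: a review that reads and comments, so Write, Edit, and git are left out
    claude_args: |
      --allowedTools "Read,mcp__github_inline_comment__create_inline_comment,Bash(gh pr comment:*),Bash(gh pr diff:*)"
```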

### Best Practices

- Be specific in your prompts
- Include expected output format
- Set clear success criteria
- Provide context about the repository
- Use inline comments for code-specific feedback
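
A short prompt that applies these practices might look like this. The repository description and review rules are hypothetical placeholders:

```yaml
# Assumption: the project details and rules below are hypothetical
prompt: |
  REPO: ${{ github.repository }}
  PR NUMBER: ${{ github.event.pull_request.number }}

  Context: this is a TypeScript REST API. Route handlers live in src/routes.

  Task: check that every new or changed route validates its input and has a test.

  Output: one inline comment per problem, then a summary comment listing each route checked.

  Done when: every changed route is marked as passing or has a comment explaining what is missing.
```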
